# Open and sign in to the Claude Science desktop app
Source: https://claude.com/docs/claude-science/get-started

Open the Claude Science desktop app, sign in, and see where your files are kept on macOS, Windows, and Linux.

> [!WARNING]
>
> **The Claude Science desktop app has closed. Claude Science is now in Claude.** This page is about the old app and is kept for reference. See the [current Claude Science docs](/docs/claude-science-in-claude/overview).
>
> Access to the standalone app ended on December 16, 2026 (January 8, 2027 for Enterprise). **Your saved work isn't deleted when access ends.** Add it to Claude at [claude.ai/move-claude-science](https://claude.ai/move-claude-science), or see the [migration FAQ](/docs/claude-science/migration-faq#get-your-work-after-app-access-ends).

These steps are for a computer where the Claude Science desktop app is already installed: open the app, then sign in with your Claude account. The app is no longer offered for download (see [Reinstalling and new computers](/docs/claude-science/update-claude-science#reinstalling-and-new-computers)).

* For which accounts can sign in to the desktop app, see [Requirements](/docs/claude-science/overview#requirements).
* For what each plan includes and how usage works, see [Plans and usage](/docs/claude-science/overview#plans-and-usage).
* If you're moving your work to Claude, see the [Migration FAQ](/docs/claude-science/migration-faq).

## Open the app

If you've used the Claude Science desktop app before, sign in with the same Claude account.

> [tab] macOS
>
> On a Mac where the Claude Science desktop app is installed, open **Claude Science** from the Dock or the **Applications** folder. On first launch, the app spends a few minutes setting up its runtime and its starter Python and R environments, then opens a new tab in your default browser. If no browser tab appears, click **Claude Science** in the Dock.
>
> **Updates.** Installing an update from inside Claude Science can switch it from a browser tab to its own window. See [Claude Science in its own window on macOS](/docs/claude-science/mac-app-window).
>
> * **If it opens in a browser tab**: Claude Science checks for updates in the background and shows **Update available** when one is ready. Choose **Restart to update** to install it.
> * **If it opens in its own window**: Claude Science downloads updates by itself and installs them when you quit. To check for an update right away, choose **Claude Science > Check for App Updates…** in the menu bar.

> [tab] Windows
>
> On a computer where the Claude Science desktop app is installed, open **Claude Science** from the Start menu or the desktop. On first launch, Claude Science sets up the sandbox and downloads its app window engine (about 150 MB) from `downloads.claude.ai` before the window appears. The first start therefore takes longer than later ones, and a notice shows progress. Setup of the starter Python and R environments continues in the background for several minutes after the window opens.
>
> **One-time Windows permission.** Claude Science may ask for one-time permission from Windows so that cells can run git and Command Prompt scripts and so that PowerShell can change folders. Choose **Yes** to have Windows ask for approval (an administrator's password if you aren't an administrator), or **No** to leave those features off. Python and R cells work either way, and you can grant the permission later with the **Ask Windows now** button under **Settings** > **Permissions**.
>
> **Notification-area icon.** Closing the window leaves Claude Science running, with an icon in the notification area of the taskbar. Click the icon to reopen the window, or choose **Quit Claude Science** from the icon's menu to stop the app.
>
> **Updates.** Claude Science checks for updates in the background and shows **Update available** when one is ready; choose **Restart to update** to install it. Administrators who distribute the app themselves can turn the background check off with `auto_update = false` under `[update]` in `config.toml` (see [Manage Claude Science on devices](/docs/claude-science/manage-on-devices#deploy-configuration-with-device-management)).
>
> **Uninstall.** To remove the app, follow the Windows steps in [If you want to remove the app](#if-you-want-to-remove-the-app).
>
> **Corporate networks.** Claude Science follows the proxy configured in Windows proxy settings and trusts corporate root certificates installed for the whole computer, so most managed PCs need no Claude Science configuration. See [Use Claude Science on a corporate network](/docs/claude-science/corporate-networks).
>
> **Differences on Windows:**
>
> * Claude runs shell commands with PowerShell. Command Prompt scripts, git inside cells, and folder changes in PowerShell need the one-time Windows permission.
> * You can grant access only to folders on local NTFS or ReFS drives. You can't grant network shares, mapped network drives, FAT or exFAT drives (many USB sticks and memory cards), or a whole drive such as `D:\`. Copy files from those locations to a local folder or attach them in the chat.
> * [Custom connectors](/docs/claude-science/custom-connectors) that run a local command start with `npx`, `node`, `python`, or the full path of a program. Connectors launched through `npm` or a `.cmd`, `.bat`, or `.ps1` file aren't supported.
> * The **Model endpoints** section of **Settings** > **Compute** (NVIDIA BioNeMo NIM) isn't available.
>
> **Linux version under WSL.** To use Claude Science from a Linux environment on your Windows computer, run the Linux command-line version under Windows Subsystem for Linux (WSL 2, not WSL 1) with Ubuntu 24.04 or later. The Windows app itself doesn't need WSL. If the Linux version is already installed in Ubuntu, start Claude Science in the Ubuntu terminal with `claude-science serve --port 8765 --no-browser`. Then open the printed link, which starts with `http://127.0.0.1:8765`, in a Windows browser. Projects you create there stay in WSL, and the Windows app keeps its own.
>
> If Claude Science under WSL shows one of these errors or problems, use the matching fix:
>
> * `daemon already running`: Claude Science is already running. Run `claude-science url` to print a fresh link, and open it in a Windows browser.
> * `port 8765 is already in use`: another program, or another copy of Claude Science, has that port. Start with a different one, for example `--port 8080`.
> * The link stops working: run `claude-science status` to check whether Claude Science is still running. If it is, run `claude-science url` for a fresh link and open it in a Windows browser. Claude Science stops when WSL shuts down, for example after `wsl --shutdown`. If it has stopped, start it again by running `claude-science serve --port 8765 --no-browser` in the Ubuntu terminal.
> * An SSH host can't be added: under WSL, Claude Science reads the SSH settings in Ubuntu's `~/.ssh`, not the ones in Windows. Copy the host's entry from `C:\Users\<you>\.ssh\config`, and its key file, into Ubuntu's `~/.ssh` folder, then run `chmod 600` on them.
> * `The database is on /mnt/*`: Claude Science's data folder is on a Windows drive, which it can't use under WSL. If that folder has work you need, don't move it or remove the database, even if the message says to. If you use Claude Science in Windows too, quit it from its notification-area icon. Before you start Claude Science again, copy the whole folder somewhere safe, and contact [Claude support](https://support.claude.com/en/articles/9015913-how-to-get-support). To start without that work, change the `data_dir` line of [config.toml](/docs/claude-science/configuration-file-reference), or the `--data-dir` you use, to a folder in your Ubuntu home folder, such as the default `~/.claude-science`. The old folder stays as it is. If you use a folder other than the default, choose a new, empty one, because Claude Science can delete files in that folder that it didn't create.
> * Claude Science opens without your work after you moved its data folder to `~/.claude-science`: the folder went inside `~/.claude-science` and kept its name. Don't move it again, and contact [Claude support](https://support.claude.com/en/articles/9015913-how-to-get-support).
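
For the Linux version under WSL, the port and data folder problems can be caught before you start. This is a minimal Bash sketch, not part of Claude Science: the helper names `pick_port` and `check_new_data_dir` are hypothetical, and it assumes WSL mounts Windows drives under `/mnt`. It only sees ports from inside Ubuntu, so it may miss a Windows program that holds the same port.

```bash
# Hypothetical helper: print the first port in the argument list that
# nothing in Ubuntu is listening on. Uses Bash's /dev/tcp redirection.
pick_port() {
  local port
  for port in "$@"; do
    if ! (exec 3<>"/dev/tcp/127.0.0.1/$port") 2>/dev/null; then
      printf '%s\n' "$port"
      return 0
    fi
  done
  return 1
}

# Hypothetical helper: vet a folder you're about to choose as a NEW data
# folder. Assumption: Windows drives are mounted under /mnt.
check_new_data_dir() {
  local dir default
  dir=$(realpath -m -- "$1")
  default=$(realpath -m -- "$HOME/.claude-science")
  case "$dir" in
    /mnt/*)
      echo "$dir is on a Windows drive; use your Ubuntu home folder" >&2
      return 1
      ;;
  esac
  # A folder other than the default should be new or empty.
  if [ "$dir" != "$default" ] && [ -d "$dir" ] && [ -n "$(ls -A -- "$dir")" ]; then
    echo "$dir isn't empty; choose a new, empty folder" >&2
    return 1
  fi
}
```

For example, `check_new_data_dir ~/.claude-science && claude-science serve --port "$(pick_port 8765 8080)" --no-browser` starts on port 8765 if it's free and falls back to 8080.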
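
Copying an SSH host from Windows into Ubuntu under WSL could look like the Bash sketch here. The helper names `print_host_entry` and `copy_windows_key` are hypothetical, as are the host name `lab` and key file `id_ed25519` in the usage example. It assumes the `C:` drive is mounted at `/mnt/c` and that the entry uses the `Host name` form.

```bash
# Hypothetical helper: print one Host block from an SSH config file,
# with Windows line endings removed.
# Assumption: the entry is written as "Host name", not "Host=name".
print_host_entry() {
  tr -d '\r' < "$1" | awk -v host="$2" '
    tolower($1) == "host" || tolower($1) == "match" {
      keep = 0
      if (tolower($1) == "host")
        for (i = 2; i <= NF; i++)
          if ($i == host) keep = 1
    }
    keep'
}

# Hypothetical helper: copy a key file into ~/.ssh (or the folder given as
# the second argument) with mode 600, without overwriting an existing key.
copy_windows_key() {
  local src="$1" dest="${2:-$HOME/.ssh}" target
  target="$dest/$(basename -- "$src")"
  mkdir -p -- "$dest" && chmod 700 -- "$dest" || return 1
  if [ -e "$target" ]; then
    echo "$target already exists; not overwriting it" >&2
    return 1
  fi
  install -m 600 -- "$src" "$target" || return 1
  # Make sure the config file exists and is private too.
  touch -- "$dest/config" && chmod 600 -- "$dest/config"
}
```

With your Windows user name in place of `<you>`, run `copy_windows_key /mnt/c/Users/<you>/.ssh/id_ed25519`, then `print_host_entry /mnt/c/Users/<you>/.ssh/config lab >> ~/.ssh/config`. If the copied entry has an `IdentityFile` line with a Windows path, change it to the key's new path under `~/.ssh`.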

> [tab] Linux
>
> Install the sandbox dependencies. The sandbox needs bubblewrap 0.8.0 or later and socat, and installing them for the whole system takes administrator (root or `sudo`) access. Claude Science runs them from system folders such as `/usr/bin` and `/usr/local/bin` and doesn't search your PATH. If you don't have administrator access, ask your system administrator to install them, or [approve a copy of your own](/docs/claude-science/run-on-remote-linux-server#approve-your-own-copy-of-bubblewrap-or-socat), such as one from conda.
>
> * Ubuntu or Debian: `sudo apt-get update && sudo apt-get install -y curl bubblewrap socat`
> * Fedora or RHEL: `sudo dnf install -y curl bubblewrap socat`
> * Arch: `sudo pacman -S curl bubblewrap socat`
>
> Ubuntu 24.04's repositories carry a new enough bubblewrap, and Ubuntu 22.04's don't. On any distribution, run `/usr/bin/bwrap --version` to confirm that the installed version is 0.8.0 or later before you start Claude Science.
>
> Where the Linux version is already installed, start it:
>
> ```bash
> claude-science serve
> ```
>
> First launch prints a local URL right away, then continues setting up its starter Python and R environments. To run Claude Science on a remote server and use it from your computer, see [Run on a remote Linux server](/docs/claude-science/run-on-remote-linux-server).
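
On Linux, the sandbox requirements can be checked in one pass before you start. This Bash sketch is only an approximation of what Claude Science looks for: the three helper names are hypothetical, it searches only `/usr/bin` and `/usr/local/bin` (Claude Science may accept other system folders or an approved copy), and it assumes GNU `sort -V` and that `bwrap --version` prints the version number as its second word.

```bash
# Hypothetical helper: succeed if version $1 is the same as or later than $2.
version_at_least() {
  [ "$(printf '%s\n%s\n' "$1" "$2" | sort -V | head -n 1)" = "$2" ]
}

# Hypothetical helper: print a tool's path without searching PATH.
# Assumption: only these two system folders are checked.
find_system_tool() {
  local dir
  for dir in /usr/bin /usr/local/bin; do
    if [ -x "$dir/$1" ]; then
      printf '%s\n' "$dir/$1"
      return 0
    fi
  done
  return 1
}

# Hypothetical helper: report the first missing or outdated dependency.
check_sandbox_deps() {
  local bwrap version
  if ! find_system_tool socat >/dev/null; then
    echo "socat isn't in a system folder" >&2
    return 1
  fi
  if ! bwrap=$(find_system_tool bwrap); then
    echo "bwrap isn't in a system folder" >&2
    return 1
  fi
  # Assumption: the output looks like "bubblewrap 0.9.0".
  version=$("$bwrap" --version | awk '{print $2}')
  if ! version_at_least "$version" 0.8.0; then
    echo "$bwrap is version $version; 0.8.0 or later is needed" >&2
    return 1
  fi
  echo "found socat and bubblewrap $version"
}
```

Run `check_sandbox_deps && claude-science serve` to start only when both tools are in place. The version sort matters because a plain text comparison would rank 0.10.0 below 0.8.0.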

To update Claude Science later, or when it asks you to update, see [Update Claude Science](/docs/claude-science/update-claude-science).
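
For administrators who distribute the Windows app themselves, the setting that turns off the background update check would look like this fragment of `config.toml`. It's a minimal sketch that assumes the file has no `[update]` table yet; if it has one, add only the key to it, because TOML doesn't allow the same table to be defined twice.

```toml
# Assumption: config.toml has no other [update] table.
[update]
# Turn off the background check for updates.
auto_update = false
```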

> [!NOTE]
>
> The Claude Science desktop app is a local application, not a website, so it has no public URL. On Windows it opens in its own window, and on Linux it opens in a browser tab. On a Mac it opens in a browser tab, or in its own window once an update has switched it over (see [Claude Science in its own window on macOS](/docs/claude-science/mac-app-window)). Always start from the application itself: **Claude Science** in **Applications** or the Dock on macOS, the Start menu on Windows, or the `claude-science` command on Linux. On a remote server, the sign-in link reaches your browser through an SSH tunnel; see [Run on a remote Linux server](/docs/claude-science/run-on-remote-linux-server).

## Sign in and complete setup

When the app opens, sign in with your Claude account. If Claude Science opens in its own window, on Windows or on a Mac, click the **Sign in on the web** button and confirm with **Continue**. Claude Science then opens claude.ai in your default browser. Once you approve the sign-in there, Claude Science continues in its own window. No API key is required.

If you approve the sign-in in your browser but Claude Science doesn't continue (for example, on a remote server where the sign-in can't return through the SSH tunnel), sign in with a code instead. This works in a browser tab and in the Windows app:

1. Go back to the Claude Science sign-in screen and select **Paste code instead**, then **Open on web**.
2. Approve access in the browser, then copy the whole code the page shows.
3. Paste the code into Claude Science. If the sign-in doesn't continue on its own, select **Continue**.

After sign-in, a setup wizard walks you through enabling connectors and skills, setting which websites Claude can access, and choosing whether memory is on. You can change these at any time in **Settings**.

> [!NOTE]
>
> Claude Science keeps your data in a single folder in your home directory: `~/.claude-science` on macOS and Linux, and `%USERPROFILE%\.claude-science` on Windows. On Linux, the `claude-science` command itself installs to `~/.local/bin`, and on Windows the app installs to `%LOCALAPPDATA%\Programs\ClaudeScience` and adds that folder to your user PATH. Beyond that, it doesn't modify your existing conda installation, R libraries, or shell configuration. To remove Claude Science, see [If you want to remove the app](#if-you-want-to-remove-the-app).

## If you want to remove the app

Before you uninstall, note that the app is no longer offered for download, even to reinstall it (see [Reinstalling and new computers](/docs/claude-science/update-claude-science#reinstalling-and-new-computers)).

Uninstalling removes the application and keeps your data folder. Your projects, artifacts, and conversation history stay on your computer until you delete that folder. On Windows, `claude-science uninstall --purge` can also delete them.

> [!WARNING]
>
> Deleting the data folder (`~/.claude-science`, or `%USERPROFILE%\.claude-science` on Windows) removes all your projects, artifacts, conversation history, environments, and settings, and signs you out. It also removes the work you could add to Claude, so add that work first at [claude.ai/move-claude-science](https://claude.ai/move-claude-science).
>
> The app can't restore its folder from your Claude account, so also copy any other files you want to keep before you delete the folder. Use **Download** on an artifact, or copy the project's folder from inside the data folder. Conversations aren't in a project's folder. To save one as a JSON file, see [Download your work](/docs/claude-science/artifacts#download-your-work). To keep all your conversations in the app, don't delete the data folder or the folder shown under **Settings > Storage > Data location**.
>
> Before you uninstall, check where your data is under **Settings > Storage > Data location**. If it shows a folder other than the default, the default folder still holds your environments and your sign-in, and it can also hold projects from before that location was set. To remove all your data:
>
> * The folder that **Data location** shows holds your current projects. Move anything else you stored there yourself out of it, then delete that folder.
> * Delete the default folder (`~/.claude-science`, or `%USERPROFILE%\.claude-science` on Windows).
>
> Files in the folders you granted Claude access to aren't affected unless they're inside the folder that **Data location** shows.
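
On macOS or Linux, one way to keep a copy of a data folder before you delete it is a plain archive, as in this Bash sketch. The helper name `backup_data_dir` and the destination `~/claude-science-backups` are hypothetical. It assumes you quit Claude Science first and that the destination is outside the folder you're copying. It preserves the files only; whether the app can load them again later isn't covered on this page.

```bash
# Hypothetical helper: archive folder $1 into folder $2 and print the
# archive's path. Assumptions: Claude Science isn't running, and $2 is
# outside $1.
backup_data_dir() {
  local src="${1%/}" out_dir="$2" base archive
  if [ ! -d "$src" ]; then
    echo "$src isn't a folder" >&2
    return 1
  fi
  mkdir -p "$out_dir" || return 1
  base=$(basename "$src")
  # Drop a leading dot so the archive isn't a hidden file.
  archive="$out_dir/${base#.}-$(date +%Y%m%d-%H%M%S).tar.gz"
  tar -czf "$archive" -C "$(dirname "$src")" "$base" || return 1
  # Read the archive back to confirm it isn't truncated.
  tar -tzf "$archive" >/dev/null || return 1
  printf '%s\n' "$archive"
}
```

Run `backup_data_dir ~/.claude-science ~/claude-science-backups`. If **Data location** shows a different folder, run it for that folder too.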

> [tab] macOS
>
> **1. Quit Claude Science**
>
> In the Dock, Control-click the **Claude Science** icon and choose **Quit**. If you started Claude Science from Terminal with `claude-science serve`, also run `claude-science stop`.
>
> **2. Move the application to the Trash**
>
> In Finder, open the **Applications** folder and move **Claude Science** to the Trash. If **Claude Science** isn't there, look in the **Applications** folder inside your home folder.
>
> **3. Remove the Terminal command**
>
> The app also adds a `claude-science` command for Terminal. Remove it with `rm ~/.local/bin/claude-science`.
>
> To remove your data as well, first add your work to Claude at [claude.ai/move-claude-science](https://claude.ai/move-claude-science), then delete the `~/.claude-science` folder. If Claude Science opened in its own window, also delete `~/Library/Application Support/Claude Science`, which holds that window's own settings and stored data.
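
To see what's left on a Mac after these steps, a read-only check like this sketch lists the locations named in the macOS steps that still exist. It deletes nothing. The helper name `list_leftovers` is hypothetical, the app bundle name `Claude Science.app` is an assumption, and it doesn't know about a custom **Data location**.

```bash
# Hypothetical helper: print each known location that still exists.
# The optional argument replaces the home folder.
list_leftovers() {
  local base="${1:-$HOME}" item
  # Assumption: the app bundle is named "Claude Science.app".
  for item in \
    "/Applications/Claude Science.app" \
    "$base/Applications/Claude Science.app" \
    "$base/.local/bin/claude-science" \
    "$base/.claude-science" \
    "$base/Library/Application Support/Claude Science"; do
    # -L also catches a symbolic link whose target is already gone.
    if [ -e "$item" ] || [ -L "$item" ]; then
      printf '%s\n' "$item"
    fi
  done
}
```

Run `list_leftovers` in Terminal. If you're keeping your data, expect `~/.claude-science` to stay in the list.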

> [tab] Windows
>
> **1. Quit Claude Science**
>
> Right-click the Claude Science icon in the notification area of the taskbar and choose **Quit Claude Science**. The uninstaller doesn't run while the app is running.
>
> **2. Uninstall the app**
>
> In Windows **Settings**, go to **Apps > Installed apps** and uninstall **Claude Science**, or run `claude-science uninstall` in a terminal. Both keep your data.
>
> > [!WARNING]
> >
> > `claude-science uninstall --purge` removes the app and permanently deletes your projects, artifacts, and conversation history, along with everything else in the same folder, including your own files. The files don't go to the Recycle Bin. To keep your work, leave out `--purge`.
>
> Before you use `--purge`, check your version with `claude-science --version` in a terminal:
>
> * **Versions 0.1.73 and later** list what they delete and ask you to type `yes` first. They delete `%USERPROFILE%\.claude-science`, including your sign-in, your environments, and any projects from before you set another data location. They keep a data location that's outside that folder.
> * **Versions 0.1.72 and earlier** don't ask. They delete the folder that **Data location** shows. If that folder isn't the default, `%USERPROFILE%\.claude-science` stays.

> [tab] Linux
>
> For the Linux version under Windows Subsystem for Linux (WSL), run these commands in the Ubuntu terminal.
>
> **1. Stop Claude Science**
>
> ```bash
> claude-science stop
> ```
>
> **2. Delete the command**
>
> ```bash
> rm ~/.local/bin/claude-science
> ```
>
> If you installed it somewhere else, `command -v claude-science` shows where.
>
> To remove your data as well, first add your work to Claude at [claude.ai/move-claude-science](https://claude.ai/move-claude-science), then delete the `~/.claude-science` folder.
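
The two Linux steps can be sketched as one Bash function that also handles a command installed somewhere other than `~/.local/bin`. The name `remove_claude_science_command` is hypothetical, and it assumes the command is on your PATH and in a folder you can write to. It leaves the data folder alone.

```bash
# Hypothetical helper: stop Claude Science, then delete the command.
# Assumption: the command is on PATH and you can write to its folder.
remove_claude_science_command() {
  local bin
  if ! bin=$(command -v claude-science) || [ ! -f "$bin" ]; then
    echo "no claude-science file found on PATH" >&2
    return 1
  fi
  # If stop exits with an error, this helper warns and continues.
  "$bin" stop || echo "claude-science stop reported an error" >&2
  rm -- "$bin"
}
```

The app can't be downloaded again, so run `remove_claude_science_command` only once you're sure you no longer need it.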

## Troubleshooting first launch

* macOS says the application isn't supported, or the app icon appears crossed out: this copy of the app is built for the other kind of Mac (Apple silicon or Intel) and can't run on this one. The app is no longer offered for download (see [Reinstalling and new computers](/docs/claude-science/update-claude-science#reinstalling-and-new-computers)).
* Nothing opened on macOS, or no browser tab appeared on Linux: on macOS, click **Claude Science** in the Dock, or open it from the **Applications** folder. On Linux, copy the printed URL into a browser on the same machine, or run `claude-science url` to print a fresh one.
* On macOS, some of Claude's tools can't start and the error mentions the Xcode license, usually right after an Xcode update: macOS won't run the Python that comes with Apple's developer tools until the license is accepted. Open Xcode and agree to the license with an administrator account, or run `sudo xcodebuild -license accept` in Terminal, then ask Claude to try again.
* A Claude Science message on Windows says the app was not installed because the file could not be confirmed: the copy you opened still runs but isn't installed. The app is no longer offered for download (see [Reinstalling and new computers](/docs/claude-science/update-claude-science#reinstalling-and-new-computers)). If your IT team distributes the app, ask them why the PC couldn't confirm the file.
* The Windows app reports that it couldn't set up the app window engine: the first launch downloads that engine from `downloads.claude.ai`, and this error usually means the app couldn't reach that domain. Check the internet connection, and on a corporate network ask IT to allow the domain (see [Network requirements](/docs/claude-science/network-requirements)).
* On Linux, the shell reports `command not found` for `claude-science`: `~/.local/bin` isn't on your PATH. Add `~/.local/bin` to your PATH in your shell profile, then open a new terminal.
* On Linux, `claude-science serve` stops with a `Sandbox unavailable:` message that says `bwrap not found in` a list of folders, or `bwrap was found on PATH at` a path: bubblewrap isn't installed in a system folder. In versions 0.1.71 and later, Claude Science runs bubblewrap and socat only from the system folders that the message lists or from a copy you've approved. It doesn't search your PATH. Install both with the command for your distribution in the Linux tab of [Open the app](#open-the-app). Without administrator access, [approve a copy of your own](/docs/claude-science/run-on-remote-linux-server#approve-your-own-copy-of-bubblewrap-or-socat) with the `claude-science sandbox approve` command that the message prints. If this happened after you ran `claude-science update`, you can [go back to version 0.1.70](/docs/claude-science/troubleshooting#not-approved). If Anthropic [requires a later version](/docs/claude-science/manage-on-devices#required-updates), Claude doesn't reply on 0.1.70 until you update.
* On Linux, `claude-science serve` stops with a `Sandbox unavailable:` message such as `/usr/bin/bwrap is too old`: the bubblewrap it names is older than 0.8.0. Check its version in a terminal with that path, for example `/usr/bin/bwrap --version`, then upgrade bubblewrap. Ubuntu 24.04's repositories carry a new enough version and Ubuntu 22.04's don't. If you can't upgrade it, [approve a newer copy of your own](/docs/claude-science/run-on-remote-linux-server#approve-your-own-copy-of-bubblewrap-or-socat).
* On Linux, `claude-science serve` stops with `Sandbox unavailable: bwrap cannot create unprivileged user namespaces`: the kernel or an AppArmor profile blocks the sandbox from creating user namespaces. The rest of the message names the settings to check on Ubuntu, Debian, and other distributions, and changing them takes administrator (`sudo`) access.
* On Linux, `claude-science serve` stops with `Sandbox unavailable: socat is required for Linux sandbox networking`: socat isn't installed in a system folder, and Claude Science doesn't search your PATH for it. Install socat with the command for your distribution in the Linux tab of [Open the app](#open-the-app). Without administrator access, you can [approve a copy of your own](/docs/claude-science/run-on-remote-linux-server#approve-your-own-copy-of-bubblewrap-or-socat) so that Claude Science starts. However, until socat is in a system folder, code that Claude runs has no network access, so environment setup fails with `Package downloads are being blocked by network policy`. If this happened after you ran `claude-science update`, you can [go back to version 0.1.70](/docs/claude-science/troubleshooting#not-approved). If Anthropic [requires a later version](/docs/claude-science/manage-on-devices#required-updates), Claude doesn't reply on 0.1.70 until you update.
* On Linux, a line starting `[sandbox]` says `sandboxed commands run without network access`, in the terminal where `claude-science serve` runs or in the output of `claude-science logs`: Claude Science started, but the sandbox has no network access. The sandbox runs socat only from system folders such as `/usr/bin`, and doesn't use a copy from conda, pixi, a cluster module, or your home folder, including a copy that you approved. Code that Claude runs can't reach the internet, and environment setup fails with `Package downloads are being blocked by network policy` even when your network blocks nothing. Install socat with the command for your distribution in the Linux tab of [Open the app](#open-the-app), or if you don't have administrator access, ask your system administrator to install it for the whole system.
* Projects from another computer don't appear: by design, Claude Science keeps your work on the computer where it's installed, so each computer starts with its own projects. Your earlier projects are still on the other computer. See [Use Claude Science on more than one computer](/docs/claude-science/multiple-computers).
* Projects you created under another sign-in on this computer don't appear automatically (for example, after you move from a personal plan to your organization's Team plan): your earlier projects are still in that sign-in's folder. To access them, select the **Review** button on the banner at the top of the home screen, or select **Review** next to **Access previously saved Claude Science work on this computer** under **Settings** > **General** > **Account**. On Team and Enterprise plans, if there's no banner and the setting is grayed out, your admin controls it. See [Access work from another sign-in on your computer](/docs/claude-science/multiple-computers#access-work-from-another-sign-in-on-your-computer).
* Sign-in stops at claude.ai: check for one of these causes.
  * Access to the app has ended for your plan (see [Get your work after app access ends](/docs/claude-science/migration-faq#get-your-work-after-app-access-ends)).
  * Your account can't use the Claude Science desktop app (see [Requirements](/docs/claude-science/overview#requirements)).
  * The redirect couldn't return to the app (in a browser tab or in the Windows app, use **Paste code instead**).
  * Your Team or Enterprise organization hasn't [enabled Claude Science](/docs/claude-science/enable-claude-science) yet.
* After you paste a code, Claude Science says the code wasn't recognized or was issued for an earlier sign-in attempt: select **Open on web** again, approve access, and paste the whole new code. If it says `PKCE state missing or expired` instead, select **Back** and follow the steps in [Sign in and complete setup](#sign-in-and-complete-setup) again.
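
For the `command not found` problem on Linux, adding `~/.local/bin` to your PATH could look like this sketch. The helper name `add_local_bin_to_path` is hypothetical, and it assumes your shell is Bash and reads `~/.bashrc`; pass a different profile file if yours doesn't.

```bash
# Hypothetical helper: append the PATH line to a shell profile only once.
# Assumption: the default profile is ~/.bashrc.
add_local_bin_to_path() {
  local profile="${1:-$HOME/.bashrc}"
  # Single quotes keep $HOME and $PATH unexpanded until the profile runs.
  local line='export PATH="$HOME/.local/bin:$PATH"'
  touch "$profile" || return 1
  if ! grep -qxF "$line" "$profile"; then
    # The leading newline guards against a file with no final newline.
    printf '\n%s\n' "$line" >> "$profile"
  fi
}
```

Run `add_local_bin_to_path`, open a new terminal, and confirm with `command -v claude-science`.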
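
For the `bwrap cannot create unprivileged user namespaces` error, a read-only check like this Bash sketch can give your administrator something concrete to look at. Both helper names are hypothetical. The three kernel settings are common ones on Ubuntu, Debian, and other distributions, and they're an assumption here: follow the settings that the error message itself names.

```bash
# Hypothetical helper: print kernel settings that commonly limit user
# namespaces. Assumption: these may differ from what the message names.
# The optional argument replaces /proc/sys.
show_userns_settings() {
  local root="${1:-/proc/sys}" key
  for key in \
    kernel/apparmor_restrict_unprivileged_userns \
    kernel/unprivileged_userns_clone \
    user/max_user_namespaces; do
    if [ -r "$root/$key" ]; then
      printf '%s = %s\n' "$key" "$(cat "$root/$key")"
    else
      printf '%s not present\n' "$key"
    fi
  done
}

# Hypothetical helper: ask bubblewrap to create a user namespace and run
# "true" in it with the root file system mounted read-only.
try_user_namespace() {
  "${1:-/usr/bin/bwrap}" --unshare-user --ro-bind / / true
}
```

Run `show_userns_settings`, then `try_user_namespace && echo ok`. Testing with bubblewrap itself is deliberate, because an AppArmor profile can allow or block user namespaces per program.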