# How the Claude Science desktop app works with your data
Source: https://claude.com/docs/claude-science/how-claude-science-works-with-your-data

What the Claude Science desktop app keeps on your computers, what it sends to Anthropic and how long Anthropic keeps it, who can access it, Anthropic's no-training and ownership commitments, and the controls available to your organization.

> [!WARNING]
>
> **The Claude Science desktop app has closed. Claude Science is now in Claude.**
>
> Access to the standalone Claude Science app ended on December 16, 2026 (January 8, 2027 for Enterprise). **Your saved work won't be deleted, but it won't move automatically.** Add it to Claude at [claude.ai/move-claude-science](https://claude.ai/move-claude-science).

The Claude Science desktop app is client-side software that your organization installs and runs on computers it controls, and Anthropic provides the Claude models the app calls. This page covers what that means for your research data.

## Model training and ownership of your work

On Team and Enterprise plans, the [Commercial Terms of Service](https://www.anthropic.com/legal/commercial-terms) apply. Under them, Anthropic "may not train models on Customer Content from Services," and, as between the parties and to the extent permitted by applicable law, your organization "retains all rights to its Inputs" and "owns its Outputs," including the analyses, code, and results your researchers produce with Claude Science. Anthropic may use content to improve its models only when your organization expressly chooses to allow it (see [Is my data used for model training?](https://privacy.claude.com/en/articles/7996868-is-my-data-used-for-model-training)).

When Claude's safeguards pause a chat and a member sends safety feedback, that feedback, including a copy of the conversation, goes to Anthropic for future improvements to its safety systems. To stop researchers from sending feedback, an Owner can turn off the **Rate chats** toggle under **Organization settings** > **Data and privacy**.

On Pro and Max plans, the [Consumer Terms of Service](https://www.anthropic.com/legal/consumer-terms), the [Anthropic Privacy Policy](https://www.anthropic.com/legal/privacy), and your Claude privacy settings in the Settings panel apply (see [Legal and compliance](/docs/claude-science/legal-and-compliance)).

### Rated chats

This section applies if you've used Claude Science with your personal account and that account is on a Free, Pro, Max, or Ultra plan, or belongs to a Team or Enterprise organization whose admin has turned on **Rate chats**. When you submit feedback by rating a reply in a chat on claude.ai or in Claude Desktop, the entire current conversation is sent to Anthropic for future improvements to its products and safety models. To learn how long Anthropic keeps it, see [How long do you store my data?](https://privacy.claude.com/en/articles/10023548-how-long-do-you-store-my-data) For Team and Enterprise plans, see [How long do you store my organization's data?](https://privacy.claude.com/en/articles/7996866-how-long-do-you-store-my-organization-s-data)

### Claude Code feedback

This section applies if you've used Claude Science with your personal account and that account is on a Pro, Max, or Ultra plan. When you submit feedback with `/feedback` or `/bug` at the Claude Code prompt, your report and the entire current conversation are sent to Anthropic for future improvements to its products and safety models. To learn how long Anthropic keeps your feedback, see [How long do you store my data?](https://privacy.claude.com/en/articles/10023548-how-long-do-you-store-my-data)
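
The two feedback sections cover different sets of plans. The following is a minimal sketch of those conditions as this page states them, assuming the account has already been used with Claude Science. The function names and lowercase plan labels are hypothetical and aren't part of any Anthropic API.

```python
# Hypothetical plan labels and helpers, for illustration only.
# Assumption: the account has already been used with Claude Science.
RATED_CHAT_PLANS = {"free", "pro", "max", "ultra"}
CODE_FEEDBACK_PLANS = {"pro", "max", "ultra"}
ORGANIZATION_PLANS = {"team", "enterprise"}


def rated_chats_applies(plan: str, rate_chats_on: bool = False) -> bool:
    """Return True if the "Rated chats" section applies to the account."""
    if plan in ORGANIZATION_PLANS:
        # Team and Enterprise depend on the admin's Rate chats toggle.
        return rate_chats_on
    return plan in RATED_CHAT_PLANS


def code_feedback_applies(plan: str) -> bool:
    """Return True if the "Claude Code feedback" section applies to the account."""
    return plan in CODE_FEEDBACK_PLANS


print(rated_chats_applies("free"), code_feedback_applies("free"))  # True False
print(rated_chats_applies("team", rate_chats_on=True))  # True
```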

## Where Claude Science desktop app data lives

| Where | What |
| - | - |
| The computer running the Claude Science desktop app | Conversation history, project files and artifacts, saved memory, most settings, and stored credentials, in a local folder Anthropic doesn't host or sync (see [Manage Claude Science on devices](/docs/claude-science/manage-on-devices)) |
| Anthropic | The items listed under [What Anthropic receives](#what-anthropic-receives) |
| Services your organization or members connect | Jobs, files, and queries sent to your SSH hosts, your Modal account, scientific model endpoints, cloud storage, and the external services called by local (Featured and custom) connectors, sandboxed code, and remote jobs. This traffic goes directly from the computer or your own compute, without passing through Anthropic (see [Admin controls](/docs/claude-science/admin-controls#organization-settings)) |

Sign-in tokens and the credentials members store for compute and cloud storage are encrypted on the computer. The rest of the local folder relies on operating-system permissions, so apply your full-disk encryption and device management policies to it.
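
Because most of the folder is protected only by operating-system permissions, it can be worth checking those permissions. The following is a minimal sketch, assuming a POSIX system such as Linux or macOS, that lists entries granting any group or other access. The helper name and demo file names are hypothetical; pass it the path of your own data folder.

```python
import os
import stat
import tempfile


def group_or_other_accessible(root: str) -> list[str]:
    """Hypothetical helper: list paths under root with any group/other mode bit set."""
    paths = [root]
    for dirpath, dirnames, filenames in os.walk(root):
        paths.extend(os.path.join(dirpath, name) for name in dirnames + filenames)

    exposed = []
    for path in paths:
        mode = os.lstat(path).st_mode
        if stat.S_ISLNK(mode):
            continue  # Skip symlinks; their own mode bits don't describe the target.
        if mode & (stat.S_IRWXG | stat.S_IRWXO):
            exposed.append(path)
    return sorted(exposed)


# Demo on a throwaway owner-only directory with hypothetical file names.
with tempfile.TemporaryDirectory() as demo_dir:
    for file_name, file_mode in (("private.txt", 0o600), ("shared.txt", 0o644)):
        file_path = os.path.join(demo_dir, file_name)
        with open(file_path, "w", encoding="utf-8") as handle:
            handle.write("example")
        os.chmod(file_path, file_mode)
    flagged = [os.path.basename(p) for p in group_or_other_accessible(demo_dir)]

print(flagged)  # ['shared.txt']
```

The check is deliberately conservative: it flags a group-readable file even when an owner-only parent directory already blocks access to it. It reads mode bits only, so it doesn't see access control lists and doesn't replace full-disk encryption.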

## What Anthropic receives

The app sends the following to Anthropic, over TLS and signed in with the member's Claude account (see [Network requirements](/docs/claude-science/network-requirements#app-connections) for the domains):

* **Requests to Claude** every time Claude responds, carrying the conversation so far, including the member's prompts, the contents of files Claude has read (PDFs included), code and command output, connector results, images Claude is shown, and recalled memory facts. Anthropic keeps these as model-call logs (see [What Anthropic keeps and for how long](#what-anthropic-keeps-and-for-how-long)).
* **Web search queries**, run by Anthropic's web search service through a third-party search provider listed among [Anthropic's subprocessors](https://www.anthropic.com/subprocessors).
* **Dictation audio**, streamed to Anthropic's speech-to-text service only while a member dictates. From version 0.1.75, if the app can't use that service, dictation doesn't start. Before that version, in a browser such as Chrome or Edge, the app fell back to the browser's built-in speech recognition when it couldn't use that service. That browser's vendor then processed the audio.
* **Safety feedback**, only when a member sends it from the [**Chat paused** card](/docs/claude-science/safeguards#when-safeguards-flag-a-message) that appears when Claude's safeguards pause a chat. It consists of the member's optional comment and a copy of that conversation (members are reminded of this before submitting), with known credential formats and email addresses redacted, and it goes to Anthropic for future improvements to its safety systems. Safety feedback isn't accepted from organizations with HIPAA compliance or customer-managed encryption keys.
* **Custom skills a member publishes**, stored with the member's claude.ai skills.
* **Usage telemetry and error reports**, which carry app, device, and timing data, plus account and organization identifiers on telemetry events, but no conversation content, file contents, or file names (see [Telemetry](/docs/claude-science/manage-on-devices#telemetry) for the device setting that turns off telemetry, error reports, and feedback).
* **Calls to connectors Anthropic hosts** from your claude.ai connector directory, which pass through Anthropic's connector service as in claude.ai, plus routine account, settings, and update traffic.
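
Safety feedback has known credential formats and email addresses redacted. The following is a minimal sketch of format-based redaction in general, not the app's implementation: the function name, placeholders, simplified email pattern, and the two sample credential formats are all assumptions for illustration.

```python
import re

# Assumed patterns for illustration; this page doesn't list the formats the app redacts.
PATTERNS = [
    (re.compile(r"\bAKIA[0-9A-Z]{16}\b"), "[CREDENTIAL]"),  # AWS-style access key ID
    (re.compile(r"\bghp_[A-Za-z0-9]{36}\b"), "[CREDENTIAL]"),  # GitHub-style token
    (re.compile(r"[A-Za-z0-9._%+-]+@[A-Za-z0-9.-]+\.[A-Za-z]{2,}"), "[EMAIL]"),
]


def redact(text: str) -> str:
    """Hypothetical helper: replace each pattern match with its placeholder."""
    for pattern, placeholder in PATTERNS:
        text = pattern.sub(placeholder, text)
    return text


print(redact("mail ada@example.org key AKIAABCDEFGHIJKLMNOP"))
# mail [EMAIL] key [CREDENTIAL]
```

Redaction of this kind removes only text that matches a known format. Sample identifiers, results, or a password written in plain words would pass through unchanged, so review a conversation before sending it as feedback.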

## What Anthropic keeps and for how long

For Team and Enterprise organizations, Anthropic processes this data under the [Data Processing Addendum](https://www.anthropic.com/legal/data-processing-addendum), encrypted at rest and in transit. Model-call logs follow Anthropic's [commercial data retention policy](https://privacy.claude.com/en/articles/7996866-how-long-do-you-store-my-organization-s-data), including its longer retention for content flagged by automated trust and safety systems or required by law.

Requests to models designated as [Covered Models](https://support.claude.com/en/articles/15425695-covered-models) are retained for 30 days to support Anthropic's safety work, as [Data retention practices for Covered Models](https://support.claude.com/en/articles/15425996-data-retention-practices-for-covered-models) describes. Feedback submissions are kept under the feedback terms in the commercial data retention policy.

## Who at Anthropic can access retained content

Human review of model-call logs, published skills, or Compliance API transcripts requires a specific reason, such as reviewing content that automated safety systems flagged, responding to a security incident, or meeting a legal obligation. Review happens through a controlled path where access is restricted to personnel whose role requires it and is logged, as the [Data Processing Addendum](https://www.anthropic.com/legal/data-processing-addendum) describes. Content reviewed this way isn't used to train Claude models.

Feedback a member chooses to send is handled separately, as [Model training and ownership of your work](#model-training-and-ownership-of-your-work) describes. [Access Transparency](https://platform.claude.com/docs/en/manage-claude/access-transparency) records don't cover the Claude apps, including Claude Science.

## Controls available to your organization

* **Organization settings** for connectors, skills, the sandbox network allowlist, SSH hosts, Modal, model endpoints, memory, and access to previously saved Claude Science work (see [Admin controls](/docs/claude-science/admin-controls)). There is no organization setting for web search, dictation, or telemetry.
* **US-only inference** (usage-based Enterprise plans) runs model inference for Claude Science requests in the United States, as for your other Claude apps (see [Enable US-only inference](https://support.claude.com/en/articles/15422948-enable-us-only-inference-for-your-organization)).
* **Device configuration** can turn off telemetry, error reports, and feedback, and can relocate the local data folder (see [Manage Claude Science on devices](/docs/claude-science/manage-on-devices)).
* **Running Claude Science next to your data**, on a Linux server or virtual machine you control, keeps datasets on your infrastructure, apart from what Claude reads into the conversation. Claude's inference still runs on Anthropic's service (see [Run on a remote Linux server](/docs/claude-science/run-on-remote-linux-server)).
* **Usage analytics** show adoption and session metrics without conversation content (see [Monitor usage](/docs/claude-science/monitor-usage)).
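
When Claude Science runs next to your data, what reaches Anthropic depends on what Claude reads, and that includes code and command output. The following is a minimal sketch of a script that prints only aggregates, so its output contains no individual rows. The helper, column names, and values are hypothetical and synthetic.

```python
import csv
import io
import statistics
from typing import TextIO


def summarize_column(handle: TextIO, column: str) -> dict:
    """Hypothetical helper: return aggregates for one numeric CSV column."""
    values = [float(row[column]) for row in csv.DictReader(handle)]
    if not values:
        raise ValueError("no data rows")
    return {"n": len(values), "mean": statistics.mean(values)}


# Synthetic stand-in for a dataset file kept on your own server.
demo_csv = io.StringIO("sample_id,od600\nS1,0.5\nS2,1.0\nS3,1.5\n")
summary = summarize_column(demo_csv, "od600")
print(summary)  # {'n': 3, 'mean': 1.0}
```

This helps only if Claude doesn't also open the raw file, and aggregates over very few rows can still reveal individual values.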

## Compliance API coverage

On Enterprise plans with the [Compliance API](https://platform.claude.com/docs/en/manage-claude/compliance-api) enabled, your organization gets a record of Claude Science settings changes and its own read-only transcripts of members' Claude Science sessions (coverage is in beta). Transcripts are kept for your organization's own retention period (6 years by default) and, in organizations that use customer-managed encryption keys, are encrypted under your key. [Retrieve session transcripts](https://platform.claude.com/docs/en/manage-claude/compliance-sessions) describes what a transcript contains and which sessions aren't captured, including those in organizations with HIPAA compliance enabled.
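
These conditions can be sketched as a small check. This is a minimal illustration rather than a Compliance API call: the function name is hypothetical, and it models only the HIPAA exclusion named on this page.

```python
def transcript_may_be_captured(plan: str, compliance_api: bool, hipaa: bool) -> bool:
    """Hypothetical helper: other exclusions may apply beyond the HIPAA one."""
    return plan == "enterprise" and compliance_api and not hipaa


print(transcript_may_be_captured("enterprise", True, False))  # True
```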

## Customer-managed encryption keys

Organizations that use [customer-managed encryption keys (CMEK)](https://platform.claude.com/docs/en/manage-claude/cmek) can turn on Claude Science. The content Anthropic stores from the app is encrypted under your key, including the model-call logs of members' conversations with Claude, skills members publish, and, for Enterprise organizations with the Compliance API enabled, session transcripts.

The app's conversation history, files, artifacts, and memory are stored on the member's computer and aren't hosted by Anthropic; of these, only what the app sends to Claude reaches Anthropic, where your key covers it as this section describes. Work members send to their own SSH hosts, Modal account, or scientific model endpoints goes directly there, not through Anthropic, and isn't under your key or any Anthropic-managed key, so review those providers' data handling. You can turn these connections off under **Organization settings** > **Claude Science**.
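
Whether your key covers a piece of data depends on where that data ends up. The following is a minimal sketch of that rule for an organization with CMEK enabled, for example as a starting point for a data inventory. The item labels and function name are hypothetical.

```python
# Hypothetical labels grouped by location. Assumption: CMEK is enabled.
STORED_BY_ANTHROPIC = {"model_call_log", "published_skill", "session_transcript"}
STORED_ON_COMPUTER = {"conversation_history", "file", "artifact", "memory"}
SENT_TO_OWN_SERVICES = {"ssh_job", "modal_job", "model_endpoint_request"}


def cmek_coverage(item: str) -> str:
    """Hypothetical helper: describe how the customer key relates to an item."""
    if item in STORED_BY_ANTHROPIC:
        return "covered"
    if item in STORED_ON_COMPUTER:
        # Only the copy sent to Claude reaches Anthropic and falls under the key.
        return "local copy not covered"
    if item in SENT_TO_OWN_SERVICES:
        return "not covered; review the provider"
    raise ValueError(f"unclassified item: {item}")


print(cmek_coverage("model_call_log"))  # covered
print(cmek_coverage("modal_job"))  # not covered; review the provider
```

Raising an error for unknown items keeps an unreviewed data flow from being reported as covered by default.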

In organizations with CMEK enabled, the app hides the **Send feedback** link on the [**Chat paused**](/docs/claude-science/safeguards#when-safeguards-flag-a-message) card.

## What isn't available for the Claude Science desktop app

The following aren't available for the Claude Science desktop app:

* Zero data retention (a Claude Code zero-data-retention arrangement covers Claude Code sessions, not Claude Science)
* Enterprise Frontier Safeguards
* Coverage under Anthropic's Business Associate Agreement (keep protected health information out of Claude Science)
* Inference through a third-party cloud platform or your own cloud tenancy

See [Admin controls](/docs/claude-science/admin-controls#how-other-admin-settings-apply-to-claude-science) for how the other claude.ai admin settings apply to the app.
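
A project review can compare its requirements against these unavailable features. The following is a minimal sketch of that comparison; the requirement labels and function name are hypothetical.

```python
# Hypothetical labels for the features this page lists as unavailable.
UNAVAILABLE = {
    "zero_data_retention",
    "enterprise_frontier_safeguards",
    "baa_coverage",
    "third_party_cloud_inference",
    "own_tenancy_inference",
}


def unmet_requirements(required: set[str]) -> list[str]:
    """Hypothetical helper: return required features the app doesn't offer."""
    return sorted(required & UNAVAILABLE)


print(unmet_requirements({"baa_coverage", "cmek"}))  # ['baa_coverage']
```

An empty result means only that none of the listed gaps apply, not that every requirement is met.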

## Related resources

* [Commercial Terms of Service](https://www.anthropic.com/legal/commercial-terms)
* [Data Processing Addendum](https://www.anthropic.com/legal/data-processing-addendum)
* [Subprocessor list](https://www.anthropic.com/subprocessors)
* [Usage Policy](https://www.anthropic.com/legal/aup)
* [Anthropic Trust Center](https://trust.anthropic.com), for certifications and security documentation
* [Admin controls](/docs/claude-science/admin-controls)