# Legal and compliance for the Claude Science desktop app
Source: https://claude.com/docs/claude-science/legal-and-compliance

Legal agreements, compliance certifications, and security information for the Claude Science desktop app.

> [!WARNING]
>
> **The Claude Science desktop app has closed. Claude Science is now in Claude.** This page is about the old app and is kept for reference. See the [current Claude Science docs](/docs/claude-science-in-claude/overview).
>
> Access to the standalone app ended on December 16, 2026 (January 8, 2027 for Enterprise). **Your saved work isn't deleted when access ends.** Add it to Claude at [claude.ai/move-claude-science](https://claude.ai/move-claude-science), or see the [migration FAQ](/docs/claude-science/migration-faq#get-your-work-after-app-access-ends).

## Legal agreements

### License

Your use of Claude Science is subject to:

- [Commercial Terms](https://www.anthropic.com/legal/commercial-terms) - for Team and Enterprise users
- [Consumer Terms of Service](https://www.anthropic.com/legal/consumer-terms) - for Pro and Max users

## Usage policy

### Acceptable use

Claude Science usage is subject to the [Anthropic Usage Policy](https://www.anthropic.com/legal/aup). Advertised usage limits for Pro and Max plans assume ordinary, individual usage of Claude Science.

### Authentication and credential use

Claude Science authenticates with Anthropic's servers using OAuth tokens. OAuth authentication is intended exclusively for purchasers of Claude Pro, Max, Team, and Enterprise subscription plans and is designed to support ordinary use of Claude Science and other native Anthropic applications. For more information about authenticating with OAuth tokens, see [Logging in to your Claude account](https://support.claude.com/en/articles/13189465-logging-in-to-your-claude-account).

Anthropic reserves the right to take measures to enforce these restrictions and may do so without prior notice.

For questions about permitted authentication methods for your use case, please [contact sales](https://www.anthropic.com/contact-sales?utm_source=claude_science&utm_medium=docs&utm_content=legal_compliance_contact_sales).

## Security and trust

### Trust and safety

For more information about trust and safety at Anthropic, see the [Anthropic Trust Center](https://trust.anthropic.com) and [Transparency Hub](https://www.anthropic.com/transparency).

### Security vulnerability reporting

Anthropic manages its security program through HackerOne. [Use this form to report vulnerabilities](https://hackerone.com/4f1f16ba-10d3-4d09-9ecc-c721aad90f24/embedded_submissions/new).

© Anthropic PBC. All rights reserved. Use is subject to applicable Anthropic Terms of Service.