# Manage the Claude Science desktop app on devices
Source: https://claude.com/docs/claude-science/manage-on-devices

The Claude Science desktop app stores member content locally. See where it writes data and how to deploy its configuration with device management.

> [!WARNING]
>
> **The Claude Science desktop app has closed. Claude Science is now in Claude.** This page is about the old app and is kept for reference. See the [current Claude Science docs](/docs/claude-science-in-claude/overview).
>
> Access to the standalone app ended on December 16, 2026 (January 8, 2027 for Enterprise). **Your saved work isn't deleted when access ends.** Add it to Claude at [claude.ai/move-claude-science](https://claude.ai/move-claude-science), or see the [migration FAQ](/docs/claude-science/migration-faq#get-your-work-after-app-access-ends).

This page covers what IT and endpoint teams need to know: where the app writes data, how to deploy configuration with device management, what changes when Claude Science opens in its own window on a Mac, what telemetry is sent, how security software sees and allows the app, and what members see when Anthropic requires an update.

## Where the app stores data

The app writes to these locations on each member's computer:

* **Configuration**: `config.toml` in the app's default data folder (`~/.claude-science/config.toml` on macOS and Linux, `%USERPROFILE%\.claude-science\config.toml` on Windows) holds the settings that you can deploy through device management. Every key is optional; the app starts with no file present.
* **Data**: the app's data directory holds conversations, generated artifacts, delegation configurations, and workspace files in a per-organization subfolder (`orgs/<organization-id>/`), stored as a local database plus files.
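
A deployment or backup script often runs under a system account, so it can help to build these paths from the member's home folder rather than from the script's own. This is a minimal sketch: the folder and file names come from this page, while the function names, the `os_name` values, and the sample user and organization ID are hypothetical.

```python
from pathlib import PurePosixPath, PureWindowsPath


def default_paths(os_name, home):
    """Return (default data folder, config.toml path) for one member.

    Hypothetical helper. `os_name` is "windows", "macos", or "linux".
    `home` is the member's home folder (%USERPROFILE% on Windows, ~ elsewhere).
    """
    # Pure paths do no disk access, so any OS's path can be built anywhere.
    path_type = PureWindowsPath if os_name == "windows" else PurePosixPath
    folder = path_type(home) / ".claude-science"
    return folder, folder / "config.toml"


def org_folder(data_dir, organization_id):
    """Return the per-organization subfolder inside a data directory."""
    return data_dir / "orgs" / organization_id


# "alex" and "example-org" are placeholder values.
folder, config = default_paths("macos", "/Users/alex")
print(config)                             # /Users/alex/.claude-science/config.toml
print(org_folder(folder, "example-org"))  # /Users/alex/.claude-science/orgs/example-org
```

`org_folder` takes the data directory as its own argument because that directory can differ from the default data folder.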

The data directory is the default data folder (`~/.claude-science/`, or `%USERPROFILE%\.claude-science\` on Windows) unless another directory is set. Sign-in tokens and the shared package environment always live under the default data folder, wherever the data directory is. What a wipe does depends on the folder it targets:

* **A wipe of the default data folder** signs the member out, and deletes their environments and any work stored there, including work from before another data directory was set. On Windows and Linux, it also makes custom connectors' sign-ins and the keys and tokens saved under **Settings > Credentials** unreadable, wherever the data directory is.
* **A wipe of the data directory** deletes the member's work, their custom connectors and those connectors' sign-ins, and the keys and tokens saved under **Settings > Credentials**. If the data directory is separate from the default data folder, the member stays signed in.

A wipe also removes the work a member could add to Claude, so have members add it first at [claude.ai/move-claude-science](https://claude.ai/move-claude-science) and copy any other files they need from the data folder. After a wipe, the member signs in again if signed out, and sets up again any connectors or keys that the wipe deleted or left unreadable.
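
The wipe rules can be sketched as a small lookup for planning a wipe. The sketch assumes that a separate data directory sits outside the default data folder, and that wiping a folder that serves as both has both sets of effects. The function name, its arguments, and the effect labels are hypothetical.

```python
def wipe_effects(target, os_name, separate_data_dir):
    """Predict what a wipe does (hypothetical planning helper).

    `target` is "default" (default data folder) or "data" (data directory).
    Assumption: a separate data directory is not nested in the default folder.
    """
    # When no other directory is set, both names refer to the same folder.
    hits_default = target == "default" or not separate_data_dir
    hits_data = target == "data" or not separate_data_dir

    effects = set()
    if hits_default:
        effects |= {
            "signed out",
            "environments deleted",
            "work in default data folder deleted",
        }
        # The items survive in the data directory but can no longer be read.
        if os_name in ("windows", "linux") and not hits_data:
            effects.add("connector sign-ins and saved credentials unreadable")
    if hits_data:
        effects |= {
            "work in data directory deleted",
            "custom connectors deleted",
            "connector sign-ins and saved credentials deleted",
        }
    return effects


for effect in sorted(wipe_effects("default", "windows", separate_data_dir=True)):
    print(effect)
```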

On Windows and macOS, the program is in these places:

* **Windows**: the program installs per user to `%LOCALAPPDATA%\Programs\ClaudeScience` and registers under the signed-in user's **Settings > Apps > Installed apps** rather than machine-wide. The app also writes launch logs and state to `%LOCALAPPDATA%\ClaudeScience` and keeps a sandbox state folder under `%LOCALAPPDATA%`. It unpacks components it runs, such as the app window engine and the sandbox launcher, under the data folder, so allow-listing by path needs both the program folder and the data folder. Uninstalling from Windows **Settings**, with `claude-science uninstall`, or with the uninstall entry's `QuietUninstallString` removes the program and sandbox state, and keeps the data directory and `%LOCALAPPDATA%\ClaudeScience`.
* **macOS**: the app is **Claude Science** in the **Applications** folder, or in the **Applications** folder inside the member's home folder. When Claude Science opens in a browser tab, it runs its program from a copy at `~/.claude-science/bin/claude-science`. When it opens in its own window, it runs the program from inside the app. In its own window, Claude Science also keeps window settings, logs, and the window's page storage, which includes unsent message drafts, in `~/Library/Application Support/Claude Science` (see [Macs where Claude Science opens in its own window](#macs-where-claude-science-opens-in-its-own-window)).
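
For path-based allow-listing on Windows, a minimal sketch of the folders to collect per member might look like this. The function and sample paths are hypothetical.

```python
from pathlib import PureWindowsPath


def windows_allow_list(local_app_data, user_profile):
    """Return candidate folders for a path allow-list (hypothetical helper)."""
    folders = [
        # Per-user program folder.
        PureWindowsPath(local_app_data, "Programs", "ClaudeScience"),
        # Default data folder.
        PureWindowsPath(user_profile, ".claude-science"),
    ]
    return folders


# "alex" is a placeholder user.
for path in windows_allow_list(r"C:\Users\alex\AppData\Local", r"C:\Users\alex"):
    print(path)
```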

Your endpoint tooling governs these folders the same way it governs any other local application data. Anthropic doesn't host a copy of these folders, so Custom Data Retention and Org Data Export don't reach them. [How Claude Science works with your data](/docs/claude-science/how-claude-science-works-with-your-data) covers what Anthropic does receive from the app, including the session transcripts available to Enterprise organizations with the Compliance API enabled.

> [!WARNING]
>
> On Windows, `claude-science uninstall --purge` removes the program and permanently deletes the member's data and `%LOCALAPPDATA%\ClaudeScience`. Version 0.1.73 and later delete the default data folder, with everything in it, and keep a data directory outside it. Version 0.1.72 and earlier delete the data directory wherever it is, without asking to confirm, and keep the default data folder if the data directory is outside it. Leave `--purge` out of removal scripts unless you want to delete the member's work.
>
> In version 0.1.73 and later, `claude-science uninstall --purge` asks for a typed `yes` unless you add `--yes` or `--quiet`. With neither flag and no terminal, it exits with code 4 and removes nothing, not even the program. With `--quiet` but not `--yes`, it keeps the default data folder if the data directory is outside it. Version 0.1.72 and earlier reject `--yes` and remove nothing.
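
Because the flags differ by version, an unattended removal script has to pick them per PC. This minimal sketch only builds the argument list and doesn't run it. The commands and flags come from this page; the function names are hypothetical, and it assumes versions are plain dotted numbers taken from your own inventory.

```python
def parse_version(text):
    """Turn "0.1.73" into (0, 1, 73). Assumes a plain dotted version."""
    return tuple(int(part) for part in text.split("."))


def uninstall_args(version, purge=False):
    """Build an unattended Windows uninstall command (hypothetical helper).

    The default leaves out --purge, so the member's data is kept.
    """
    args = ["claude-science", "uninstall"]
    if purge:
        args.append("--purge")
        # 0.1.73 and later exit with code 4 when they can't prompt for "yes".
        # Earlier versions reject --yes and remove nothing.
        if parse_version(version) >= (0, 1, 73):
            args.append("--yes")
    return args


print(" ".join(uninstall_args("0.1.73")))              # claude-science uninstall
print(" ".join(uninstall_args("0.1.72", purge=True)))  # claude-science uninstall --purge
```

Comparing tuples of integers rather than strings keeps `0.1.100` ordered after `0.1.73`.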

## Deploy configuration with device management

To set configuration keys organization-wide, deploy the per-member `config.toml` (at the path given under [Where the app stores data](#where-the-app-stores-data)) through your MDM or endpoint tool. Claude Science doesn't read its settings from a system-level managed-preferences file or registry policy keys, so there's no native MDM configuration channel on any operating system. Deploying the per-member `config.toml` is the supported approach.

The sandbox network allowlist and the package mirror can instead be set once for every member under **Organization settings > Claude Science** (see [Organization settings](/docs/claude-science/admin-controls#organization-settings)).

The keys most relevant to admins are:

| Key | Effect |
| - | - |
| `disable_telemetry = true` | Stops the app from sending product-usage telemetry and error reports to Anthropic. |
| `data_dir = "<path>"` | Keeps conversations, artifacts, and workspaces in a managed location (for example, a new folder your backup tooling covers). Work already on the computer stays in the old folder, and Claude Science no longer shows it. On macOS, keep the data folder inside the member's home folder. |
| `auto_update = false` under `[update]` | Turns off the background check for updates. On a Mac where Claude Science opens in its own window, the key requires version 0.1.69 or later. A member can still check for and install an update from inside Claude Science. |
| `enabled = false` under `[sandbox.network]` | Blocks network access from the app's local code-execution sandbox. The similarly named `network_isolated` key under `[sandbox]` doesn't control this. |

Put `disable_telemetry` and `data_dir` at the top of the file, above the first line in square brackets, such as `[update]`. In TOML, keys below such a line belong to that table, so Claude Science ignores these two keys there and shows no message. Moving a misplaced `data_dir` line to the top makes it take effect but doesn't move work already on the computer, so members can stop seeing that work in Claude Science.
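
A minimal sketch of both halves of this rule: one function renders a `config.toml` with the four keys from the table in a valid order, and another flags top-level keys placed below a bracketed line. The function names and sample path are hypothetical, and the check is a simple line scan that assumes no multi-line strings or arrays in the file.

```python
import json

TOP_LEVEL_KEYS = ("disable_telemetry", "data_dir")


def render_config(data_dir):
    """Render a sample config.toml (hypothetical helper)."""
    # json.dumps quotes the path and escapes Windows backslashes,
    # which a TOML basic string also requires.
    quoted = json.dumps(data_dir, ensure_ascii=False)
    lines = [
        "disable_telemetry = true",
        f"data_dir = {quoted}",
        "",
        "[update]",
        "auto_update = false",
        "",
        "[sandbox.network]",
        "enabled = false",
    ]
    return "\n".join(lines) + "\n"


def misplaced_keys(config_text):
    """List top-level keys that appear below the first bracketed line.

    Assumption: no multi-line strings or arrays in the file.
    """
    found = []
    below_bracket = False
    for raw_line in config_text.splitlines():
        line = raw_line.strip()
        if line.startswith("["):
            below_bracket = True
        elif below_bracket:
            key = line.split("=", 1)[0].strip()
            if key in TOP_LEVEL_KEYS:
                found.append(key)
    return found


# Placeholder path inside a member's home folder.
print(render_config("/Users/alex/ClaudeScienceData"))
print(misplaced_keys("[update]\ndisable_telemetry = true\n"))  # ['disable_telemetry']
```

Every key is optional, so drop the lines for settings you don't want to change. The check only reports a misplaced `data_dir` instead of moving it, because moving it can hide members' existing work.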

The [configuration file reference](/docs/claude-science/configuration-file-reference) documents the network-related keys and their defaults, and [Use Claude Science on a corporate network](/docs/claude-science/corporate-networks) covers the proxy, TLS-inspection, and mirror settings.

## Macs where Claude Science opens in its own window

On a Mac, Claude Science opens either in a browser tab or in its own window. When a member installs an update from inside Claude Science, the update can switch Claude Science to its own window. It switches only if the member's account owns the installed app and can replace it, so a copy that device management installed as root never switches. When the account that owns the app switches it, Claude Science opens in its own window for every account that opens that copy.
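
To estimate which copies could switch, a script can compare the app's owner with the member's account. This is a minimal sketch, not the app's own check. It assumes that "can replace it" means write access to both the app and its parent folder, and that the script runs as the member. The function names are hypothetical.

```python
import os


def may_switch(owner_uid, member_uid, can_replace):
    """Apply the switch rule. A root-owned copy (uid 0) never switches."""
    return owner_uid != 0 and owner_uid == member_uid and can_replace


def app_may_switch(app_path):
    """Check one installed copy. Run as the member, not as root."""
    app_path = os.path.abspath(app_path)
    # Assumption: replacing the app needs write access to it and its folder.
    can_replace = os.access(app_path, os.W_OK) and os.access(
        os.path.dirname(app_path), os.W_OK
    )
    return may_switch(os.stat(app_path).st_uid, os.getuid(), can_replace)


# 501 is a placeholder user ID.
print(may_switch(owner_uid=501, member_uid=501, can_replace=True))  # True
print(may_switch(owner_uid=0, member_uid=501, can_replace=False))   # False
```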

Claude Science in its own window has the bundle identifier `com.anthropic.claudescience`, so macOS treats it as a different app from Claude Science in a browser tab. Add an entry for `com.anthropic.claudescience` to any Privacy Preferences Policy Control (PPPC) profile that grants Claude Science access. An allow-list rule on the Apple Team ID `Q6L2SF6YDW` covers both apps, and also the app's helper programs, which are signed with identifiers such as `com.anthropic.claudescience.helper`.
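
One way to inventory which Macs run the own-window app is to read the bundle identifier from the app's `Info.plist`. A minimal sketch, assuming the standard macOS bundle layout (`Contents/Info.plist`); the function names and the `com.example.other` identifier are hypothetical.

```python
import plistlib
from pathlib import Path

OWN_WINDOW_ID = "com.anthropic.claudescience"


def is_own_window_plist(plist_bytes):
    """Return True if the plist carries the own-window bundle identifier."""
    # plistlib.loads detects both XML and binary plists.
    info = plistlib.loads(plist_bytes)
    return info.get("CFBundleIdentifier") == OWN_WINDOW_ID


def opens_in_own_window(app_path):
    """Check an installed app. Assumption: standard .app bundle layout."""
    plist_path = Path(app_path) / "Contents" / "Info.plist"
    return is_own_window_plist(plist_path.read_bytes())


sample = plistlib.dumps({"CFBundleIdentifier": OWN_WINDOW_ID})
other = plistlib.dumps({"CFBundleIdentifier": "com.example.other"})
print(is_own_window_plist(sample), is_own_window_plist(other))  # True False
```

The comparison is exact rather than a prefix match, so helper identifiers such as `com.anthropic.claudescience.helper` don't count as the app.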

Claude Science in a browser tab and in its own window get updates in different ways:

| What differs | In a browser tab | In its own window |
| - | - | - |
| Updates | Checks in the background and shows **Update available** | Downloads updates by itself and installs them when the app quits |
| Connections for updates | Use the app's proxy settings | Use the proxy in macOS network settings and the certificates that macOS trusts (see [Proxy and certificates for updates in the Mac app window](/docs/claude-science/corporate-networks#proxy-and-certificates-for-updates-in-the-mac-app-window)) |

If the member's account can't write to the app or its folder, Claude Science in its own window doesn't check for updates in the background. The member can still choose **Claude Science > Check for App Updates…**, and macOS then asks for an administrator's password to install the update.

Setting `auto_update = false` under `[update]` doesn't stop Claude Science from switching to its own window, because a member can still install an update from inside Claude Science.

## Telemetry

The app sends product-usage telemetry (event counts and timings, not conversation content) to Anthropic. There's no in-app setting for this; consent is covered by your organization's acceptance of Anthropic's commercial terms.

When the app runs into an error, it also sends an error report to the error-reporting service Anthropic uses. The report identifies the error type and where it occurred in Claude Science's own code, and includes the app version, its runtime version, the operating system version, and the app's most recent telemetry events. The app redacts each report on the member's computer before sending it: error messages are removed, and code locations outside Claude Science's own code are blanked. Reports contain no conversation content, research data, file contents, or file paths, and no usernames, account identifiers, or organization identifiers.

To turn telemetry and error reports off on managed devices, do either of the following:

* Set `disable_telemetry = true` at the top of `config.toml`, above the first line in square brackets (deployable through MDM).
* Set the `DO_NOT_TRACK` environment variable (for example, to `1`) where the app reads it at launch. See [How the environment variables reach the app](/docs/claude-science/corporate-networks#how-the-environment-variables-reach-the-app).

Both are device-level settings. There's no per-member or per-organization telemetry toggle in Organization settings.
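
If members already have a `config.toml` you don't want to overwrite, a script can add the key in place. This minimal sketch works on the file's text, assumes no multi-line strings in the file, and uses a hypothetical function name.

```python
def with_telemetry_disabled(config_text):
    """Return config text with disable_telemetry = true on the first line.

    Hypothetical helper. Assumption: no multi-line strings in the file.
    """
    # Drop any existing disable_telemetry line, misplaced or not,
    # because TOML doesn't allow a key to be defined twice in one table.
    kept = [
        line
        for line in config_text.splitlines()
        if line.split("=", 1)[0].strip() != "disable_telemetry"
    ]
    return "\n".join(["disable_telemetry = true", *kept]) + "\n"


before = "[update]\nauto_update = false\ndisable_telemetry = true\n"
print(with_telemetry_disabled(before), end="")
# disable_telemetry = true
# [update]
# auto_update = false
```

Running the function again on its own output changes nothing, so it can run on every device-management check-in.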

## Endpoint detection and response

Claude Science runs analysis code inside a local sandbox on the member's computer:

* **macOS**: sandboxed analysis processes run as ordinary child processes and are visible to host-level EDR tools.
* **Windows**: sandboxed analysis processes run under the member's account inside a Windows AppContainer, the operating system's built-in app isolation, started by a sandbox launcher that ships inside the app, without WSL or Hyper-V. Windows asks once, optionally, for administrator approval so that Command Prompt scripts and git can run inside cells and PowerShell cells can change folders, while Python and R cells work without it. If security software holds the sandbox launcher or quarantines files in an analysis environment, Claude Science names the affected folder in its error message so you can add an exclusion.
* **Linux**: sandboxed processes run inside a separate PID namespace with an isolated process view, so host-level EDR won't see them as ordinary children of the app.

## Windows signing certificate

Claude Science for Windows is signed by Anthropic, PBC. If your security software allows apps by their signature, allow the publisher, Anthropic, PBC, rather than one exact certificate, because a renewed certificate has a new thumbprint.

If you allow by SHA-1 thumbprint, keep both of these on your list until every PC runs version 0.1.61 or later:

* **From version 0.1.61**: `60C2D9C51F09822FFF4F194DE9EEDB67451292D1` (valid until October 28, 2027)
* **Through version 0.1.60**: `0D7581D2C51C59DF686C3000C70BF543F9F6C6CB`

After the certificate used through version 0.1.60 expires, Windows still treats the versions signed with it as validly signed, because each signature carries a trusted timestamp.
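
The thumbprint rule can be sketched as a check against your fleet's installed versions. The thumbprints and the 0.1.61 cutoff come from this page; the function name and sample versions are hypothetical, and the sketch assumes plain dotted version numbers from your own inventory.

```python
FROM_0_1_61 = "60C2D9C51F09822FFF4F194DE9EEDB67451292D1"
THROUGH_0_1_60 = "0D7581D2C51C59DF686C3000C70BF543F9F6C6CB"


def thumbprints_to_allow(fleet_versions):
    """Return the SHA-1 thumbprints to keep (hypothetical helper)."""
    # Assumption: versions are plain dotted numbers such as "0.1.61".
    versions = [tuple(int(p) for p in v.split(".")) for v in fleet_versions]
    # An empty inventory proves nothing, so it keeps both thumbprints.
    if versions and all(v >= (0, 1, 61) for v in versions):
        return {FROM_0_1_61}
    return {FROM_0_1_61, THROUGH_0_1_60}


print(len(thumbprints_to_allow(["0.1.60", "0.1.73"])))  # 2
print(len(thumbprints_to_allow(["0.1.61", "0.1.73"])))  # 1
```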

## Required updates

Anthropic may set a minimum supported version of the app. When a member's installed version falls below that floor, the app tells the member to [update Claude Science](/docs/claude-science/update-claude-science), and Claude doesn't reply until the member updates. Admins don't configure this floor; it's set by Anthropic. If you've turned off the background check for updates, tell members to update from inside Claude Science when Anthropic raises the floor. The app is no longer offered for download, so your MDM or endpoint tool can push only copies you already have.