# Claude Science migration FAQ
Source: https://claude.com/docs/claude-science/migration-faq

Claude Science has moved from the standalone app [into Claude](https://claude.ai/science), and you can bring your work with you.

> [!WARNING]
>
> **The Claude Science desktop app has closed. Claude Science is now in Claude.**
>
> Access to the standalone Claude Science app ended on December 16, 2026 (January 8, 2027 for Enterprise). **Your saved work won't be deleted, but it won't move automatically.** Add it to Claude at [claude.ai/move-claude-science](https://claude.ai/move-claude-science).

Claude Science isn't going away. Once you turn on Claude Science (beta) in Claude, you can still analyze data, connect to remote compute, search scientific databases, review the literature, and create reproducible figures. Your work stays on your computer or server, and you can bring it into Claude even after access to the standalone app ends. On Team and Enterprise, your admin may need to allow it first. If it isn't available to you yet, see [What if I can't use Claude Science in Claude, or add my work, yet?](#what-if-i-cant-use-claude-science-in-claude-or-add-my-work-yet)

The app's end dates apply even if Claude Science isn't available to you yet. You don't need the standalone app to [add your work to Claude](#how-do-i-move-my-app-work-to-claude). The app is no longer available to download, including to reinstall it or use it on another computer.

## Get your work after app access ends

If you can't sign in to the standalone Claude Science desktop app, **your projects, chats, and saved files are still on the computer or server where you used it.** You don't need the app to add them to Claude.

On Team and Enterprise, your admin may need to allow adding your work first. Organizations with HIPAA compliance enabled can't add work after March 31, 2027.

1. On that computer, quit the standalone Claude Science app if it's open. Closing its window isn't enough.
2. Go to [claude.ai/move-claude-science](https://claude.ai/move-claude-science).
3. Follow the steps to choose the projects to add.

> [!WARNING]
>
> Don't erase that computer or delete the `.claude-science` folder (or any other data location you chose). It may have the only copy of your app work.

* **You used a server or uninstalled the app:** You can [still add your work](#what-if-i-used-another-computer-or-a-server-or-uninstalled-the-app).
* **You need a file now, or can't add your work:** [Copy your files without the app](#how-do-i-get-my-files-without-the-app).
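
Because that folder may hold the only copy of your app work, you may want a backup before you do anything else. This is a minimal sketch for Mac or Linux, assuming the app is quit, the backup location is outside the data folder, and your institution's data policies allow a copy. The `backup_claude_science` helper and the archive name are hypothetical, not part of the app.

```shell
# Hypothetical helper: archive the data folder without changing it.
# Usage: backup_claude_science <data folder> <backup folder>
backup_claude_science() {
  src=$1
  dest=$2
  mkdir -p "$dest" || return 1
  # Assumed file name: one archive per day.
  archive="$dest/claude-science-backup-$(date +%Y%m%d).tar.gz"
  # -C switches to the parent folder so the archive stores relative paths.
  tar -czf "$archive" -C "$(dirname "$src")" "$(basename "$src")" || return 1
  echo "$archive"
}
```

For example, `backup_claude_science "$HOME/.claude-science" "$HOME/backups"` prints the path of the archive it creates. If you chose another data location, back that up too.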

## Member FAQs

> [accordion] I used to use the app. Is Claude Science going away?
>
> No. It's the same Claude Science, now in Claude. Your projects can come with you, with their chats and files. Project memory can too, unless your organization has HIPAA compliance enabled. Some connections need setting up again, including remote compute, which your admin may need to allow first.

> [accordion] What's new in Claude?
>
> Claude Science works alongside the chats, skills, and connectors you already have in Claude.
>
> * **Work from any computer:** There's nothing to install. Code runs in the cloud by default, and work you do in Claude follows you from one computer to the next.
> * **Check in from your phone:** Start a long job on your server or cluster, then [check on it from the Claude mobile app](/docs/claude-science-in-claude/your-own-compute#check-on-a-job-from-your-phone).
> * **Explore results in redesigned viewers:** On a computer, open figures, proteins, molecules, and genome tracks. [Click part of a figure](/docs/claude-science-in-claude/artifacts#question-or-refine-a-result-with-claude) to ask about it or change it.
> * **Send a link to a result:** Open a figure, table, or protein structure and select **Share**.
> * **Work with your team (Team and Enterprise):** [Share a new analysis or a project you moved](/docs/claude-science-in-claude/work-with-your-team), so teammates can explore your results and pick up where you left off.
> * **Build a pipeline once for your lab (Team and Enterprise):** [Bundle it as a plugin](/docs/claude-science-in-claude/work-with-your-team#share-a-pipeline-as-a-skill-or-plugin) that teammates can run on their own data.
> * **Choose when Claude checks its work:** The Reviewer runs on demand by default, which helps you manage your usage. Turn on [auto-review](/docs/claude-science-in-claude/core-concepts#auto-review) when you want it.
>
> On Team and Enterprise, your admin may need to turn on some of these, and some aren't available to every organization.

> [accordion] Will I lose access to my Claude Science app work?
>
> Your app work won't be deleted. It stays where it is, but you can't open it in the app after your app access ends. You can still add it to Claude later at [claude.ai/move-claude-science](https://claude.ai/move-claude-science) (on Team and Enterprise, if your admin allows it and it's available for your organization). Organizations with HIPAA compliance enabled can't add work after March 31, 2027.
>
> The app [clears](/docs/claude-science/troubleshooting#a-file-that-claude-made-is-gone) files that Claude made but didn't save as artifacts or into your folders, like some results of remote jobs. Those files don't come over. You can still [copy results that stayed on your cluster or server](#what-happens-to-running-jobs-when-my-app-access-ends).
>
> Work you did in the standalone app after adding your projects to Claude isn't added automatically. To bring it over, add your work again, unless you've since shared, upgraded, or archived the project in Claude.

> [accordion] How do I move my app work to Claude?
>
> Your app work is saved on the computer or server where the app is installed, not in your Claude account, so we can't move it for you automatically. You choose what to add. Adding work uploads a copy to your Claude account. The originals stay where they are.
>
> 1. On the computer where you used the app, quit the app if it's open. Closing its window isn't enough.
> 2. Open [claude.ai/move-claude-science](https://claude.ai/move-claude-science). Check that you're signed in to the Claude account and organization you want to add your work to.
> 3. Follow the steps to choose the **orgs** folder inside your Claude Science folder.
> 4. Choose the projects to add, and review what comes with them.
>
> If you used another account or organization on the same computer, you can add its work, too. Some organizations' work can't be added to another. You also may not be able to add work from a Team or Enterprise organization that you've left or that you use with a different login. The copy follows the settings of the account or organization you add it to, so make sure you're allowed to move it. Memories about you, websites you allowed, and skills you published don't come with it. To add your memories, and on Pro, Max, or Ultra the websites you allowed, sign in to the account and organization you used them with.
>
> How long it takes depends on how much you add. You can add more at any time, including after your access ends, and you don't need access to the standalone app to do it. Organizations with HIPAA compliance enabled can't add work after March 31, 2027.
>
> On Team and Enterprise, your admin may first need to turn on Claude Science or allow you to add your app work. Adding work may also not be available for your organization yet.

> [accordion] What if I used another computer or a server, or uninstalled the app?
>
> The standalone Claude Science app keeps your work in a folder called `.claude-science` in your home folder, unless you chose another location. The app shows that location in **Settings > Storage > Data location**. A location you chose in Settings also appears on the line that starts with `data_dir =` in `.claude-science/config.toml`. Don't delete the folder.
>
> If you chose another location, `.claude-science` may also have an **orgs** folder, with earlier projects. Add your work from both locations, one at a time.
>
> * **Another computer:** Repeat the steps on each computer where you used the app. You can't add app work from a phone.
> * **Uninstalled:** Uninstalling keeps your work in that folder. You can't reinstall the app, but you don't need it to add your work to Claude. On Windows, don't uninstall with `--purge`, which permanently deletes your work.
> * **Remote server:** Stop the app on the server with `claude-science stop`. If your institution's data policies allow it, copy the **orgs** folder from that folder on the server to your computer, then follow the same steps and choose the copied folder.
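
To find every **orgs** folder on a Mac or Linux machine, or to copy one from a server, you could use a sketch like this one. It assumes `data_dir` holds a double-quoted absolute path, that you've already run `claude-science stop` on the server, and that the server uses the default location. The helper names are hypothetical.

```shell
# Hypothetical helper: print each orgs folder that exists on this machine.
# Usage: list_orgs_dirs [path to .claude-science]
list_orgs_dirs() {
  base=${1:-"$HOME/.claude-science"}
  if [ -d "$base/orgs" ]; then
    echo "$base/orgs"
  fi
  custom=""
  if [ -f "$base/config.toml" ]; then
    # Assumption: the line looks like data_dir = "/absolute/path".
    custom=$(sed -n 's/^data_dir *= *"\([^"]*\)".*/\1/p' "$base/config.toml" | head -n 1)
  fi
  if [ -n "$custom" ] && [ "$custom" != "$base" ] && [ -d "$custom/orgs" ]; then
    echo "$custom/orgs"
  fi
}

# Hypothetical helper: copy orgs from a server into a local folder.
# Usage: copy_orgs_from_server <user@host> <local folder>
copy_orgs_from_server() {
  host=$1
  dest=$2
  mkdir -p "$dest" || return 1
  # Assumption: default location, relative to the remote home folder.
  # -r copies recursively; -p keeps modification times.
  scp -rp "$host:.claude-science/orgs" "$dest/"
}
```

If `list_orgs_dirs` prints two paths, add your work from each one separately. For a server, copying into a new folder keeps its **orgs** folder apart from any **orgs** folder already on your computer.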

> [accordion] What comes over, and what doesn't?
>
> > [!NOTE]
> >
> > If your organization has HIPAA compliance enabled, your skills, Specialists, and memories (including project memory) don't come over. What your code printed doesn't come over either, unless it's repeated in something that does. If you still have access to the standalone app, [download or copy your skills and Specialists](#how-do-i-download-my-work-from-the-app) to keep them.
>
> **Comes over with the projects you choose:**
>
> * Chats. You can continue each one where you left off, unless your organization uses Claude Science [in Cowork only](/docs/claude-science-in-claude/overview#how-claude-science-differs-in-cowork). Very long chats show their first and newest messages, with the full text as a file in the project. A chat that can't be added as a chat comes as a text file in its project.
> * Saved files, including figures and PDFs, with a record of how each was made where the app saved one. To use a file over 30 MB that came over, start a new chat in its project.
> * Project instructions.
> * Project memory. Claude uses it in new chats in the project. In chats you moved, Claude can read it but can't add to it. If memory is off in a moved chat, start a new chat in the project.
>
> A project with more than about 2,000 files or 10 GB may come over as several projects, with "(older chats)" or "(more files)" after the name.
>
> **These come too, if you choose them:**
>
> * Memories about you.
> * Specialists, each as its own plugin you can turn on or off.
> * Custom skills, including drafts, uploads, and GitHub imports. Published skills are already in Claude.
> * Websites you allowed (Pro, Max, and Ultra).
>
> Featured connectors are included in Claude Science. Specialists and skills arrive turned off if they were off in the app, or had restrictions there that can't carry over. You can turn them on in Plugins or Customize, whichever your sidebar shows.
>
> Specialists and custom skills keep their instructions, but steps that used tools only the app had, like its environment manager, may not run in Claude. If a step doesn't run, ask Claude for another way to do it.
>
> **Doesn't come over automatically, but you can set it up again in Claude:**
>
> * Connector sign-ins, custom connectors, and cloud storage connections, where Claude supports them. On Team and Enterprise, an Owner usually [adds custom connectors](/docs/connectors/custom/add-unlisted#on-a-team-or-enterprise-plan), then you connect with your own account.
> * Remote compute, like clusters and lab machines (Pro, Max, and Ultra, or Team and Enterprise where it's available and your admin allows it). It now connects over HTTPS with remote control, which we recommend, or over SSH.
> * Permissions you gave the app. Add folders from the + menu in the Claude desktop app, choose Auto or Manual in the chat box, and choose "Always allow" for connector actions when Claude asks. The same choice is in Plugins or Customize > Connectors, whichever your sidebar shows. On Team and Enterprise, your admin may limit these options.
> * Websites you allowed (Team and Enterprise). Copy your list, or find it in the full report you can download after adding, and ask your admin to add them.
> * Package mirror settings saved on your computer. You can [use a package mirror](/docs/claude-science-in-claude/tools-and-environments#use-a-package-mirror) in the virtual machine on your own computer.
> * API keys for sites that a plugin lists (on Team and Enterprise, once your admin turns on **API keys for plugins**). You can [save the key again](/docs/claude-science-in-claude/connectors-and-skills#save-an-api-key-for-a-site) in Claude. Claude doesn't use the key while the site is in your allowed websites.
> * Modal connections. A new [plugin](https://claude.ai/directory/modal) for Modal is available in the Claude Directory. You keep your Modal account, images, and data.
> * BioNeMo NIM connections. A new [plugin](https://claude.ai/directory/plugins/ccda11ff-a89f-4ea5-978a-c4d053db6028@anthropic-plugin-directory) for NVIDIA BioNeMo NIM is available in the Claude Directory.
>
> **Doesn't come over, and isn't available in Claude yet:**
>
> * Other saved credentials, like passwords and API keys for sites that no plugin lists. Some services let you sign in instead.
>
> **Doesn't come over, and stays where it is:**
>
> * Older versions of files.
> * Files over 250 MB. The limit is 30 MB for most images, for some other files, and on the Free plan. You can attach some skipped files to a chat separately. If a file within these limits was skipped for its size, add your work again.
> * Files that look like credentials.
> * Files you hid. If you still have access to the standalone app, you can bring them over: open the project's **Files**, select **Artifacts > Hidden**, and choose **Unhide** from each file's menu. Then quit the app and add your work again.
> * Bookmarks, side chats, and unsent comments. If you still have access to the standalone app, copy any text you want to keep.
> * Code you typed in a chat's **Notebook**, and what it printed, except code in the record of how a saved file was made. If you still have access to the standalone app, you can keep a copy: open the chat's menu, choose **View notebook**, then select **.ipynb**. You get a zip file. Its notebooks don't include plots. Repeat for each chat.
> * Other tools' results, helper agents' replies, and earlier versions of edited messages. Most code Claude ran comes as separate files in the project, with what it printed, and doesn't show in chats.
> * Specialists and custom skills, if your admin blocks custom skills (Team and Enterprise). If you still have access to the standalone app, you can download or copy them. See [How do I download my work from the app?](#how-do-i-download-my-work-from-the-app)
>
> When you finish, you'll see any skipped skills, Specialists, or large files on the last screen, and you can download the full report. On Pro, Max, and Ultra, that screen also has an **Add** button for some of your custom connectors, so you don't have to type them in again. To keep older versions of files, see [How do I download my work from the app?](#how-do-i-download-my-work-from-the-app)
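
To get a rough idea of which files might be skipped for size before you add your work, you could list files over the 250 MB or 30 MB limit. This sketch for Mac or Linux assumes 1 MB means 1,000,000 bytes, which may differ slightly from how Claude counts. The `list_large_files` helper is hypothetical.

```shell
# Hypothetical helper: list files larger than a limit given in MB.
# Usage: list_large_files <orgs folder> [limit in MB, default 250]
list_large_files() {
  dir=$1
  limit_mb=${2:-250}
  # Assumption: 1 MB = 1,000,000 bytes.
  limit_bytes=$((limit_mb * 1000 * 1000))
  # The c suffix makes find compare sizes in bytes; + means "larger than".
  find "$dir" -type f -size +"${limit_bytes}"c
}
```

For example, `list_large_files "$HOME/.claude-science/orgs" 30` checks against the lower limit. The list may include older file versions and app data that wouldn't come over anyway, so treat the full report as the final word.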

> [accordion] What's changing?
>
> In Claude, you use Claude Science in a chat instead of in a separate app. On Team and Enterprise, some features, like searching scientific databases and connecting to remote compute, may not be available for your organization.
>
> * **Where code runs:** In the cloud by default, where data loaded in memory may be cleared sooner when a chat is idle. This doesn't delete your files, but Claude may need to rerun code to load your data again.
> * **Your own compute:** You can [connect remote compute](/docs/claude-science-in-claude/your-own-compute), like your HPC cluster, for GPU and other large jobs. For smaller jobs, you can run code on your own computer through the Claude desktop app (on Enterprise, once your admin turns it on), which keeps data loaded longer. To help protect your Mac or Windows PC, code there runs by default in a virtual machine, separate from your other software and from files you haven't added.
> * **Websites:** In the cloud, code can reach the sites your plugins and settings allow. To add one, go to Settings > Capabilities (on Team and Enterprise, ask your admin), wait a few minutes, then start a new chat.
> * **Auto-review:** Off until you [turn it on](/docs/claude-science-in-claude/core-concepts#auto-review), even if it was on in the app. It draws down your usage faster. It runs when Claude finishes an analysis, not partway through. On Team and Enterprise, your admin needs to allow it first. If it doesn't run in a chat you added from the app, start a new chat. If auto-review is off, you can still [run the Reviewer on demand](/docs/claude-science-in-claude/overview#check-claude%E2%80%99s-work).
> * **Side chats, including `/btw`:** Not available yet. We're exploring ways to let you break in without stopping Claude's work.
> * **Molecule sketcher:** On a computer, ask Claude for a molecule file, open it, and select **Edit** to draw. Select **Done**, then **Save** to have Claude [save your edit](/docs/claude-science-in-claude/interactive-viewers#edit-a-molecule).
> * **Projects:** Projects you add from the app become classic projects, where you can use Claude Science.

> [accordion] Can Claude Science run code on my own computer?
>
> Yes, [through the Claude desktop app](/docs/claude-science-in-claude/your-own-compute#on-your-own-computer) on a Mac, a Linux computer, or a Windows PC. On Enterprise, your admin needs to turn it on first. To help protect your Mac or Windows PC, code runs by default in a virtual machine, separate from your other software and from files you haven't added. Code there can read and save files in folders you add to the chat.
>
> You can run code directly on an Apple silicon Mac, a Linux computer, or a [Windows 11 PC](/docs/claude-science-in-claude/your-own-compute#run-code-directly-on-windows) to use its installed software (on Team and Enterprise, once your admin allows it), but your files are less protected than in the virtual machine.
>
> Otherwise, for large files, large jobs, or GPUs, [connect a server or cluster](/docs/claude-science-in-claude/your-own-compute#on-a-server-lab-machine-or-cluster) instead. When you connect your own Apple silicon Mac or Linux computer the same way, Claude works with large files where they are and can use the computer's GPU (on a Mac, [with extra setup](/docs/claude-science-in-claude/your-own-compute#use-the-gpu-on-a-mac)). On Windows, [connect to Windows Subsystem for Linux (WSL)](/docs/claude-science-in-claude/your-own-compute#connect-to-wsl-on-windows).

> [accordion] Can I connect my lab's server or cluster?
>
> Yes, if it runs Linux (including [WSL](/docs/claude-science-in-claude/your-own-compute#connect-to-wsl-on-windows)) or is an Apple silicon Mac. If you used SSH in the standalone app, you still can. Connect each machine again, in either of these ways:
>
> * **Remote control (recommended):** [Run one command on the machine](/docs/claude-science-in-claude/your-own-compute#connect-with-remote-control). Code runs in a [sandbox](/docs/claude-science-in-claude/your-own-compute#turn-off-the-sandbox) by default. This helps keep your machine and data safe by limiting which files and sites the code can reach.
> * **SSH:** [Connect from the Claude desktop app](/docs/claude-science-in-claude/your-own-compute#connect-over-ssh) with your existing SSH key. As in the standalone app, shell commands run without a sandbox.
>
> On Team and Enterprise, SSH is on by default, and your admin needs to turn on remote control. These options aren't available to every organization yet. Organizations with HIPAA compliance enabled can't use remote control and have [their own steps for SSH](/docs/claude-science-in-claude/your-own-compute#hipaa-organizations).
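
If you're not sure a lab machine meets the platform requirement (Linux, including WSL, or an Apple silicon Mac), a quick check like this one may help. It's a sketch that only looks at the operating system and processor, not at your plan or admin settings, and `check_platform` is a hypothetical name.

```shell
# Hypothetical helper: compare this machine with the platforms listed above.
# Usage: check_platform [os] [arch]  (defaults come from uname)
check_platform() {
  os=${1:-$(uname -s)}
  arch=${2:-$(uname -m)}
  case "$os/$arch" in
    # WSL reports Linux; Apple silicon Macs report Darwin and arm64.
    Linux/*|Darwin/arm64) echo "supported" ;;
    *) echo "not supported" ;;
  esac
}
```

Run `check_platform` on the machine you want to connect. A terminal running under Rosetta on an Apple silicon Mac reports `x86_64`, so use a native terminal there.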

> [accordion] What if I can't use Claude Science in Claude, or add my work, yet?
>
> Your app work stays where it is. If you still have access to the standalone app, download anything you'll need in the meantime. If your access has ended, see how to [copy your files](#how-do-i-get-my-files-without-the-app) and [read your chats](#how-do-i-read-my-chats-without-the-app) without the app. Check [claude.ai/science](https://claude.ai/science) to see if Claude Science is available to you.
>
> * **Your plan:** Claude Science needs a Pro, Max, Ultra, Team, or Enterprise plan. It's in beta, and isn't available to some Team and Enterprise organizations yet. If you're on the Free plan and used the app with this account, you may be able to add some of your app projects to Claude at [claude.ai/move-claude-science](https://claude.ai/move-claude-science), but you need a paid plan to use Claude Science.
> * **Your admin hasn't set it up:** If it's available for your organization, ask your admin to turn on Claude Science on the [admin settings page](https://claude.ai/admin-settings/claude-science). If you see **Request access** at [claude.ai/science](https://claude.ai/science), select it to ask them.
> * **Your admin doesn't allow you to add app work to Claude:** Keep your own copies of your files and chats. If your admin allows it later, you can still add your original work.
>   See [What if my organization doesn't allow adding my app work to Claude?](#what-if-my-organization-doesnt-allow-adding-my-app-work-to-claude)
> * **Your organization is waiting for access:** You may be able to [add your app work to Claude](https://claude.ai/move-claude-science) in the meantime, if your admin allows it.

> [accordion] What if my organization doesn't allow adding my app work to Claude?
>
> Your app work won't be deleted. It stays on the computer or server where you used the app, but you can't open it in the app after December 16, 2026 (January 8, 2027 for Enterprise).
>
> 1. **Ask your admin if they can allow it.** A small number of organizations don't have this option yet because of their data and compliance configuration.
> 2. **If you still have access to the standalone app, download what you need.** See [How do I download my work from the app?](#how-do-i-download-my-work-from-the-app) After access ends, you can [copy your files without the app](#how-do-i-get-my-files-without-the-app).
> 3. **Keep your [Claude Science folder](#what-if-i-used-another-computer-or-a-server-or-uninstalled-the-app).** If your organization allows you to add your app work to Claude later, you can still add your work, even after your access to the standalone app ends. Organizations with HIPAA compliance enabled can't add work after March 31, 2027.

> [accordion] How do I download my work from the app?
>
> You don't need to download your work to move it to Claude. Download it only if you can't add it at [claude.ai/move-claude-science](https://claude.ai/move-claude-science) or if you want your own copies, like of older file versions. If your organization has HIPAA compliance enabled, download or copy your skills and Specialists, since they don't come over.
>
> These steps need access to the standalone Claude Science app. If your access has ended, see how to [copy your files](#how-do-i-get-my-files-without-the-app) and [read your chats](#how-do-i-read-my-chats-without-the-app) without it.
>
> * **Files Claude created:** Open a project, select its name, then **Download artifacts…**. Check the files you want (hidden files start unchecked), then select **Download**. You get a zip file with the newest version of each file, without comments. Repeat for each project.
> * **Files you uploaded:** Open **Files** and choose **Download** from the file's menu.
> * **Older versions of a file:** Open the file, use the arrows next to the version number, like v3, to go to the version you want, then select the **Download** icon. Older versions are marked "(old)." Repeat for each version.
> * **Chats:** Open the chat's menu, choose **Export session**, then select **Download**. You get a JSON file of the chat. It doesn't include files, so download those too. Repeat for each chat.
> * **Custom skills:** Open **Settings > Skills**, select a skill, then choose **Download skill** from its menu. Repeat for each skill. Skills marked **Draft** can't be downloaded, but you can copy their folders from the **skills** folder inside your **orgs** folder.
> * **Specialists:** Open **Settings > Specialists**, select one, and copy its **Instructions**. Note its description, skills, and connectors, too. Repeat for each Specialist.
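
Since draft skills can't be downloaded, copying their folders might look like this on Mac or Linux. The `copy_skill_folders` helper is hypothetical.

```shell
# Hypothetical helper: copy each skills folder found under orgs.
# Usage: copy_skill_folders <orgs folder> <destination folder>
copy_skill_folders() {
  orgs=$1
  dest=$2
  find "$orgs" -type d -name skills | while IFS= read -r dir; do
    # Name each copy after its parent folder so copies don't collide.
    target="$dest/$(basename "$(dirname "$dir")")"
    mkdir -p "$target" && cp -Rp "$dir" "$target/"
  done
}
```

For example, `copy_skill_folders "$HOME/.claude-science/orgs" "$HOME/skills-copy"` copies the folders and leaves the originals unchanged.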

> [accordion] How do I get my files without the app?
>
> Files that the standalone Claude Science app saved to your projects, like figures and reports, are ordinary files on the computer or server where you used the app.
>
> 1. Search the **orgs** folder for one word from the file's name, such as "figure". If you [chose another location](#what-if-i-used-another-computer-or-a-server-or-uninstalled-the-app), search its **orgs** folder too.
>    * **Mac or Linux:** In a terminal, run `find ~/.claude-science/orgs -iname "*figure*"` to list each match's path. On a Mac, paste a path in **Go > Go to Folder** in Finder.
>    * **Windows:** Paste `%USERPROFILE%\.claude-science\orgs` in File Explorer's address bar, then search for `*figure*`.
>    * **If you don't see your file:** Search for its extension instead, like `*.csv` in place of `*figure*`. Names in this folder leave out accented and non-English letters, and a file renamed in the app may still have its old name.
> 2. Copy the files you need. Each version is a separate file, with a name like `v1a2b3c4d_Figure2.png`. Don't move, rename, or edit the originals, so you can still add them to Claude.
>
> These steps don't include chats. To get your chats, or copy your files all at once, see [How do I read my chats without the app?](#how-do-i-read-my-chats-without-the-app)
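
On Mac or Linux, the search and copy steps could be combined as in this minimal sketch. It keeps each stored file name, including its version prefix, so different versions stay separate. It assumes file paths don't contain line breaks, and `copy_matches` is a hypothetical name.

```shell
# Hypothetical helper: copy files whose names contain a word.
# Usage: copy_matches <orgs folder> <word> <destination folder>
copy_matches() {
  orgs=$1
  word=$2
  dest=$3
  mkdir -p "$dest" || return 1
  # -iname matches without regard to case. Assumption: no line breaks in paths.
  find "$orgs" -type f -iname "*$word*" | while IFS= read -r file; do
    target="$dest/$(basename "$file")"
    # Skip names that were already copied instead of overwriting them.
    if [ ! -e "$target" ]; then
      cp -p "$file" "$target" && echo "$target"
    fi
  done
}
```

For example, `copy_matches "$HOME/.claude-science/orgs" figure "$HOME/recovered"` prints the path of each copy. Pass `.csv` as the word to search by extension instead. You can rename the copies freely, since the originals aren't touched.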

> [accordion] How do I read my chats without the app?
>
> Add them to Claude at [claude.ai/move-claude-science](https://claude.ai/move-claude-science). If you can't, and you're allowed to use [Claude Code](https://code.claude.com/docs/en/overview) with those chats, it can read them and save them on your computer, along with copies of your files.
>
> 1. Fully quit the standalone Claude Science app (on a server, run `claude-science stop`), and start Claude Code on the same computer or server.
> 2. Paste this prompt into Claude Code. If you started the app with `--data-dir` or `--config`, add your data folder's path to the prompt.
>
> ```text
> Export all my Claude Science app chats from the operon-cli.db files in ~/.claude-science/orgs, and in the data_dir of ~/.claude-science/config.toml if it has one, to Markdown in a new folder, and copy my saved files there under the names they have in the app, if my disk has room for them. Work from copies, including any -wal files, and don't change the originals. On Windows, you can read them with the built-in winsqlite3.dll.
> ```
>
> If you can't use Claude Code, see [What if my organization doesn't allow adding my app work to Claude?](#what-if-my-organization-doesnt-allow-adding-my-app-work-to-claude)
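
The prompt asks Claude Code to work from copies that include any `-wal` files. Assuming the `operon-cli.db` files are SQLite databases, which the prompt's wording suggests, recent changes can still be in the `-wal` file, so a copy without it may miss them. This sketch for Mac or Linux makes those copies with the app quit. The `copy_chat_dbs` helper is hypothetical.

```shell
# Hypothetical helper: copy each chat database and its -wal file, if any.
# Usage: copy_chat_dbs <orgs folder> <destination folder>
copy_chat_dbs() {
  orgs=${1%/}
  dest=$2
  find "$orgs" -type f -name 'operon-cli.db' | while IFS= read -r db; do
    # Keep the path below orgs so databases with the same name don't collide.
    rel=${db#"$orgs"/}
    mkdir -p "$dest/$(dirname "$rel")"
    cp -p "$db" "$dest/$rel"
    # Assumption: SQLite, where the -wal file must stay next to its database.
    if [ -f "$db-wal" ]; then
      cp -p "$db-wal" "$dest/$rel-wal"
    fi
    echo "$dest/$rel"
  done
}
```

The helper prints the path of each copied database. If you have the `sqlite3` command-line tool, `sqlite3 <copied database> .tables` lists a copy's tables without opening the original.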

> [accordion] What happens to running jobs when my app access ends?
>
> Jobs that Claude [sent to a cluster or server over SSH](/docs/claude-science/remote-compute-clusters#running-jobs) keep running until they finish or reach their time limit, but their results don't move to Claude automatically.
>
> To get the results of a job that was still running when your access ended, or files over about 100 MB that stayed on your cluster or server:
>
> 1. Find the scratch directory that the standalone app used on your cluster or server. If you're not sure where it is, try common locations like `$SCRATCH`, `$WORK`, `/scratch/$USER`, `~/scratch`, or `~/.claude-science-scratch`.
> 2. Once the job finishes, log in to your cluster or server and run `ls -lt <scratch directory>/.claude-science/jobs/`. Each job has its own folder, with the most recently changed first.
> 3. Copy the files you need from the job's folder.
>
> Modal jobs also keep running and billing, but their results can be lost unless Claude [wrote them to a Modal Volume](/docs/claude-science/compute-providers#running-cloud-jobs).
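
If you don't remember the scratch directory, a sketch like this one, run on the cluster or server, checks the common locations listed in the steps and shows any job folders it finds. It assumes your scratch directory is one of those locations, and `list_recent_jobs` is a hypothetical name.

```shell
# Hypothetical helper: list job folders in common scratch locations.
list_recent_jobs() {
  # Assumption: the app used one of these locations. Unset variables are skipped.
  for dir in "${SCRATCH:-}" "${WORK:-}" "/scratch/${USER:-}" \
             "$HOME/scratch" "$HOME/.claude-science-scratch"; do
    jobs_dir="$dir/.claude-science/jobs"
    if [ -n "$dir" ] && [ -d "$jobs_dir" ]; then
      echo "$jobs_dir"
      # -t sorts by modification time, most recently changed first.
      ls -lt "$jobs_dir"
    fi
  done
}
```

If `list_recent_jobs` prints nothing, the app probably used a different scratch directory, and you can add that path to the list.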

> [accordion] Do Claude Science plugins work in Claude Code?
>
> Not yet. You can use Claude Science in chats in Claude on the web and in the Claude desktop app.

> [accordion] How do I download a file after I add it to Claude?
>
> Open the project on claude.ai or in the Claude desktop app, and select **Files** or **Context**, whichever you see. Open the file, then select the **Download** icon. Some file types, like `.exe` and `.js`, can't be downloaded.

> [accordion] Who can see my work after I add it?
>
> Projects you add are private to you until you share them. On Team and Enterprise, they're stored in your organization's account, and your organization may be able to access them, like through data exports.

## Admin FAQs

> [accordion] What do I need to do?
>
> After the transition, access is simpler. Members use Claude Science in the same place as their other work in Claude, and you no longer manage a separate app. Some settings from the Claude Science app don't carry over, so review your Claude settings before you turn it on. Some features, like searching scientific databases and connecting to remote compute, may not be available for your organization.
>
> If your organization has zero data retention for Claude Code, follow [these steps](/docs/claude-science-in-claude/overview#organizations-with-zero-data-retention) in place of steps 1 and 2 below. If it has HIPAA compliance enabled, start with [the steps for HIPAA organizations](/docs/claude-science-in-claude/overview#hipaa-organizations).
>
> Once Claude Science is available for your organization, follow these steps, even though member access to the standalone app has ended:
>
> 1. If **Chat and Cowork unified** is off, decide who should get it. **Turning it on gives it to everyone with a User, Admin, or Owner role**, even if they don't use Claude Science.
>    * To leave members out on Enterprise, first give them a [custom role](https://support.claude.com/en/articles/13930452-manage-custom-roles-on-enterprise-plans) with the features they need, set their role to **Custom**, and check that none of their custom roles includes **Chat and Cowork unified**.
>    * When you're ready, go to **Organization settings > Capabilities**, make sure **Cloud code execution and file creation** is on, then turn on **Chat and Cowork unified**. If you see a list of custom roles, uncheck any that shouldn't get it.
>    * To keep **Chat and Cowork unified** off, [set up Claude Science for Cowork](/docs/claude-science-in-claude/overview#organizations-without-chat-and-cowork-unified) (with fewer features) in place of steps 1 and 2.
> 2. Go to **Organization settings > Claude Science**, select **Set up**, and follow the steps to turn on Claude Science in Claude. Having the standalone Claude Science app turned on doesn't do this for you. Network access in **Set up** applies to your whole organization and usually starts on.
>    * If you use custom roles, members who should use Claude Science also need **Chat**, **Code execution and file creation**, and **Chat and Cowork unified** in **Organization settings > Roles**. Editing a role changes it for everyone who has it.
>    * To give these to just your scientists, create a new role and assign it to a group with only those members. They keep their other permissions. A new role starts with all your organization's models, so if you [limit models or effort by role](/docs/organization/model-access#how-model-access-combines-across-custom-roles), set the same limits on its **Models** tab.
> 3. If you see **Allow members to add previous Claude Science app work**, make sure it's on, so members can add their app work and keep working on it in Claude.
> 4. On Enterprise, check that the right members have access.
>    * If you limited the app by role, **Only certain groups** starts selected during setup. If you keep it selected, no connectors are added, and no plugins turn on until you [add groups](https://support.claude.com/en/articles/13837433-manage-plugins-for-your-organization) at the end of setup. To add groups later, go to [**Organization settings > Claude Science**](https://claude.ai/admin-settings/claude-science) and select **Set access** next to each set of plugins.
>    * To let members add app work, go to **Organization settings > Roles** and, if you see **Add previous Claude Science app work**, turn it on in the [custom roles](https://support.claude.com/en/articles/13930452-manage-custom-roles-on-enterprise-plans) that need it.
> 5. To let members [save their own API keys](/docs/claude-science-in-claude/connectors-and-skills#save-an-api-key-for-a-site) for sites that plugins list, turn on **API keys for plugins** in **Organization settings > Capabilities**. Saved keys work only for code that runs in the cloud.
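
Steps 1 and 2 above combine organization settings with role permissions, so it can help to read them as a single checklist. This is a minimal sketch for reasoning about one member, not a Claude API: `Org`, `Member`, and `missing_for_science` are hypothetical names. It assumes a member's permissions add up across their custom roles and that User, Admin, and Owner roles need nothing extra. It leaves out the Cowork-only path and group access to plugins.

```python
from __future__ import annotations

from dataclasses import dataclass, field

# Permissions step 2 asks for when a member's role is set to Custom.
REQUIRED_ROLE_PERMISSIONS = {
    "Chat",
    "Code execution and file creation",
    "Chat and Cowork unified",
}


@dataclass
class Org:  # hypothetical model of the organization-wide settings
    cloud_code_execution: bool  # Capabilities > Cloud code execution and file creation
    chat_cowork_unified: bool   # Capabilities > Chat and Cowork unified
    science_set_up: bool        # Claude Science > Set up completed


@dataclass
class Member:  # hypothetical model of one member
    role: str  # "User", "Admin", "Owner", or "Custom"
    custom_roles: list[set[str]] = field(default_factory=list)


def missing_for_science(org: Org, member: Member) -> list[str]:
    """Return what still needs turning on for this member, in step order."""
    missing = []
    if not org.cloud_code_execution:
        missing.append("org: Cloud code execution and file creation")
    if not org.chat_cowork_unified:
        missing.append("org: Chat and Cowork unified")
    if not org.science_set_up:
        missing.append("org: Set up")
    if member.role == "Custom":
        # Assumption: permissions are the union of all custom roles.
        granted = set().union(*member.custom_roles)
        for name in sorted(REQUIRED_ROLE_PERMISSIONS - granted):
            missing.append(f"role: {name}")
    return missing


org = Org(cloud_code_execution=True, chat_cowork_unified=True, science_set_up=True)
scientist = Member("Custom", [{"Chat"}, {"Chat and Cowork unified"}])
print(missing_for_science(org, scientist))
# ['role: Code execution and file creation']
```

The union is also why step 1 asks you to check every custom role a left-out member has: one role that includes **Chat and Cowork unified** is enough to grant it.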

> [accordion] What if I don't turn it on, or it isn't available for my organization yet?
>
> Now that access to the standalone app has ended, members can use Claude Science only once it's available for your organization and you turn it on. Their app work stays where it is, but they can't use the app to access it.
>
> We're adding support for more organizations. To check yours, go to [**Organization settings > Claude Science**](https://claude.ai/admin-settings/claude-science).
>
> * **If you're waiting for access:** We'll email you when you can turn it on. In the meantime, members may be able to add their app work to Claude if **Allow members to add previous Claude Science app work** is on.
> * **If your data and compliance configuration isn't supported yet:** As an Owner or Primary Owner, go to **Organization settings > Claude Science**. If **Allow members to add previous Claude Science app work** is available, you can turn it on so members can add their work to Claude. If you use custom roles, also turn on **Add previous Claude Science app work** in **Organization settings > Roles**. If it's unavailable or you leave it off, ask members to keep their own copies of the files and chats they need. See how to [copy files](#how-do-i-get-my-files-without-the-app) and [read chats](#how-do-i-read-my-chats-without-the-app) without the standalone app.
> * **If your organization has HIPAA compliance enabled:** Members can't add work after March 31, 2027.
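
The conditions above can be read as one check for whether a member can add app work on a given day. This is a rough sketch, not a Claude API: `can_add_app_work` and its parameters are hypothetical. It assumes March 31, 2027 itself is still allowed for HIPAA organizations and ignores time zones.

```python
from datetime import date

# Last day HIPAA organizations can add work (assumed inclusive).
HIPAA_LAST_DAY = date(2027, 3, 31)


def can_add_app_work(
    setting_on: bool,       # Allow members to add previous Claude Science app work
    has_custom_role: bool,  # the member's access comes from custom roles
    role_allows: bool,      # Add previous Claude Science app work, in Roles
    hipaa: bool,
    today: date,
) -> bool:
    """Hypothetical check; an unavailable setting counts as off."""
    if not setting_on:
        return False
    if has_custom_role and not role_allows:
        return False
    if hipaa and today > HIPAA_LAST_DAY:
        return False
    return True


print(can_add_app_work(True, True, True, True, date(2027, 3, 31)))  # True
print(can_add_app_work(True, True, True, True, date(2027, 4, 1)))   # False
```

Whenever the check is false, members should keep their own copies of the files and chats they need.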

> [accordion] What changes for members in the app?
>
> * Access to the standalone app ended on December 16, 2026 (January 8, 2027 for Enterprise). Point members to [Get your work after app access ends](#get-your-work-after-app-access-ends).
> * Members can use Claude Science once it's available for your organization and you turn it on.

> [accordion] How do members move their app work, and can I prevent it?
>
> Members choose which work to add at [claude.ai/move-claude-science](https://claude.ai/move-claude-science), from the computer where they used the app. "What comes over, and what doesn't?" lists what's included. They can include work they did in another organization or account (like an individual plan they used before your team's plan) if it's stored on their computer. Work from some organizations can't be added to a different organization. Members can send you their list of allowed websites so you can add those sites for your organization.
>
> To prevent members from adding work to your organization, turn off **Allow members to add previous Claude Science app work**. Members' work stays where it is, and they can add it later if you turn the setting back on. Organizations with HIPAA compliance enabled can't add work after March 31, 2027. Ask members to keep their own copies of the files and chats they need. See how to [copy files](#how-do-i-get-my-files-without-the-app) and [read chats](#how-do-i-read-my-chats-without-the-app) without the standalone app.
>
> This setting doesn't stop members from adding your organization's work to another organization or account they use. That copy follows the other organization's or account's settings.
>
> The setting's starting state depends on your organization:
>
> * **If your data and compliance configuration isn't supported yet:** If the setting is available, it's off until you turn it on.
> * **If your organization has HIPAA or FERPA compliance enabled, customer-managed encryption keys (CMEK), or zero data retention for Claude Code:** **Set up** doesn't turn this setting on for you. To let members add their work, turn it on yourself in [**Organization settings > Claude Science**](https://claude.ai/admin-settings/claude-science).
> * **Other Team organizations:** The setting is on, unless you turned off the app's setting, "Allow members to access Claude Science work previously saved on their computer." Either way, it starts on when you first go through **Set up**, so turn it off there if you don't want it.
> * **Other Enterprise organizations:** Until you first go through **Set up**, this setting matches what you chose in the app, or is off if you didn't choose. In **Set up**, it's on by default, so turn it off there if you don't want it.
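
The four cases above can be sketched as one function that returns the setting's starting value before you change it yourself. This is a reading aid, not a Claude API: `starting_value` and its parameters are hypothetical. It assumes the cases apply in the order listed, and that organizations with HIPAA, FERPA, CMEK, or zero data retention start with the setting off.

```python
from typing import Optional


def starting_value(
    plan: str,                   # "team" or "enterprise"
    config_supported: bool,      # data and compliance configuration is supported
    strict_compliance: bool,     # HIPAA, FERPA, CMEK, or zero data retention
    app_choice: Optional[bool],  # the app's setting; None if you never chose
    in_set_up: bool,             # first time going through Set up
) -> bool:
    """Hypothetical default for the setting that lets members add app work."""
    if not config_supported:
        return False  # off until you turn it on, if it's available at all
    if strict_compliance:
        return False  # assumption: off, since Set up doesn't turn it on
    if in_set_up:
        return True  # Team and Enterprise both start on in Set up
    if plan == "team":
        return app_choice is not False  # on unless turned off in the app
    if plan == "enterprise":
        return app_choice is True  # matches the app, off if never chosen
    raise ValueError(f"unknown plan: {plan}")


# Same inputs, no choice made in the app, before Set up.
print(starting_value("team", True, False, None, False))        # True
print(starting_value("enterprise", True, False, None, False))  # False
```

In this reading, Team and Enterprise differ only before **Set up**, and only when nothing was chosen in the app.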

> [accordion] Do my organization's app settings carry over automatically?
>
> Mostly no. For most Team organizations, the app's setting for previously saved work carries over to **Allow members to add previous Claude Science app work** until you first go through **Set up**, where it starts on. Review plugins, connectors, network access, and memory when you set up Claude Science. Modal, NVIDIA BioNeMo NIM, and custom connector settings don't carry over. Your organization's [package mirror](/docs/claude-science-in-claude/tools-and-environments#use-a-package-mirror) carries over to the virtual machine on members' computers, except in organizations with HIPAA compliance enabled.
>
> Where SSH is available, your organization's **SSH** setting carries over, but members need to connect each machine again. **Remote Control** is a [separate setting](/docs/claude-science-in-claude/your-own-compute#team-and-enterprise-plans), so you can leave it off and still allow SSH. If you use custom roles and had the standalone app turned on, [turn on **Connect to SSH hosts**](/docs/claude-science-in-claude/your-own-compute#team-and-enterprise-plans) for every role that needs SSH, including roles that didn't have the app.

> [accordion] Which data and reporting controls apply?
>
> Work that members add is stored in your organization's Claude account. Work that isn't added stays where it is.
>
> * **Team:** Copies added to Claude are kept under our [standard data retention practices](https://privacy.claude.com/en/articles/7996866-how-long-do-you-store-my-organization-s-data).
> * **Enterprise:** Added projects and the chats inside them follow your organization's data retention settings for projects. Other items, like artifacts, skills, and memories, may follow different rules.

## For members and admins

> [accordion] Does pricing or billing change?
>
> No. Claude Science is still included in your plan, with nothing separate to buy.
>
> * **Pro, Max, and Ultra:** Usage counts toward the same limits as the rest of Claude, and usage credits work as they do today.
> * **Team:** Usage counts toward the same limits as the rest of Claude, and your organization's extra usage settings still apply.
> * **Enterprise:** Usage is billed as it is today, under your organization's existing usage and spend settings.

> [accordion] Does Life Sciences Verification Program (LSVP) access carry over?
>
> Yes, [LSVP](https://support.claude.com/en/articles/16975617) access carries over. On Team and Enterprise, your organization's approval stays in place. If your admin has assigned you one approved use case, it applies in Claude chats. If you have more than one (High-risk use cases count toward this), see [how to choose a use case for each chat](https://support.claude.com/en/articles/16975617). Ask your admin if you're not sure which use cases you have. On Enterprise, access still follows the custom roles the program is assigned to.

> [accordion] I have more questions. Where do I go?
>
> Contact [Claude support](https://support.claude.com/en/articles/9015913-how-to-get-support). Members can ask their admin about organization settings. Admins can read [Turn on Claude Science](/docs/claude-science-in-claude/overview#turn-on-claude-science), and Enterprise admins can contact their Anthropic account team.