# Claude Science migration FAQ for admins
Source: https://claude.com/docs/claude-science/migration-faq-admins

Find the end-of-access dates for the Claude Science desktop app, and see what to do if you manage it for a Team or Enterprise organization.

> [!WARNING]
>
> **The Claude Science desktop app has closed. Claude Science is now in Claude.**
>
> Access to the standalone Claude Science app ended on December 16, 2026 (January 8, 2027 for Enterprise). **Your saved work won't be deleted, but it won't move automatically.** Add it to Claude at [claude.ai/move-claude-science](https://claude.ai/move-claude-science).

See the [migration FAQ](/docs/claude-science/migration-faq#admin-faqs) for what admins and members need to know.

## Dates for the Claude Science desktop app

Access to the Claude Science desktop app ended on the date for your plan:

* **Pro, Max, Ultra, and Team plans**: December 16, 2026
* **Enterprise plans**: January 8, 2027

The app is no longer available to download, even to reinstall it or to install it on another computer.