# Monitor Claude Science usage
Source: https://claude.com/docs/claude-science/monitor-usage

Track Claude Science adoption and usage in Analytics and through the Admin API, and see what counts as Claude Science spend.

> [!NOTE]
>
> **Claude Science has moved into Claude.** The standalone Claude Science desktop app has closed, and Claude Science is now available to [turn on in Claude](/docs/claude-science-in-claude/overview#turn-on-claude-science). If you used the app before, [add your work to Claude](https://claude.ai/move-claude-science) or see the [migration FAQ](/docs/claude-science/migration-faq).

You can track Claude Science adoption in Analytics and through the Admin API. The standalone Claude Science desktop app used the same seat as the rest of claude.ai, and its usage counted the same way as Claude Code and Cowork usage (see [Plans and usage](/docs/claude-science/overview#plans-and-usage)).

Using the [Claude Science plugin](/docs/claude-science-in-claude/overview) in Claude adds to the counts of active members, sessions, and skills. Other counts, such as messages, cover only the standalone app.

Once Claude uses one of the plugin's tools or skills in a chat, the rest of that reply counts as Claude Science spend. The following count as Chat or Cowork spend instead:

* Replies that don't use the plugin, even in the same chat
* Plugin use in organizations with restrictions such as HIPAA or customer-managed encryption keys
* Plugin use before December 18, 2026

## Analytics

Open Analytics from the user menu and select the Claude Science tab to see adoption and session metrics for this product. To see spend, or to compare active members across products, select Claude Science in the product filter on the Overview tab.

The Monitor usage link in Organization settings > Claude Science opens Analytics.

## Admin API

The Claude Enterprise Admin API (Enterprise plans only) returns Claude Science usage alongside your other products.

`GET /v1/organizations/analytics/users` returns these per-member metrics in the `science_metrics` object:

| Field | Description |
| - | - |
| `distinct_session_count` | Number of distinct Claude Science sessions. Null on aggregated rows where a distinct count can't be computed. |
| `message_count` | Number of messages sent in Claude Science sessions. |
| `delegation_count` | Number of delegations (handoffs to a specialized agent) in Claude Science sessions. |
| `remote_compute_job_count` | Number of remote compute jobs launched from Claude Science sessions. |
| `skills_used_count` | Total number of skill invocations in Claude Science sessions. |
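
Because the session count can be null, code that totals these fields needs to handle the missing value. The sketch below shows one way to do that. The field names come from the table, while the row layout (a list of objects, each holding `science_metrics`), the `total_science_metrics` helper, and the sample values are assumptions. It also assumes no session appears in more than one row.

```python
import json

FIELDS = (
    "distinct_session_count",
    "message_count",
    "delegation_count",
    "remote_compute_job_count",
    "skills_used_count",
)


def total_science_metrics(rows):
    """Hypothetical helper: sum each field across member rows."""
    totals = {field: 0 for field in FIELDS}
    for row in rows:
        metrics = row["science_metrics"]  # assumed row layout
        for field in FIELDS:
            value = metrics[field]
            if value is None or totals[field] is None:
                # A null makes the total unknown, so don't treat it as zero.
                totals[field] = None
            else:
                totals[field] += value
    return totals


# Made-up sample rows; JSON null becomes None when parsed.
rows = json.loads("""[
  {"science_metrics": {"distinct_session_count": 3, "message_count": 20,
    "delegation_count": 1, "remote_compute_job_count": 2, "skills_used_count": 4}},
  {"science_metrics": {"distinct_session_count": null, "message_count": 5,
    "delegation_count": 0, "remote_compute_job_count": 1, "skills_used_count": 6}}
]""")
totals = total_science_metrics(rows)
print(totals["message_count"], totals["distinct_session_count"])
# 25 None
```

Keeping the total as `None` avoids reporting an undercount as if it were exact.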

See the Admin API reference for authentication and the full schema.
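
As a starting point, a request to the per-member endpoint might look like the sketch below. The method and path come from this page. Both helper functions are hypothetical, so confirm authentication and any required query parameters in the reference first.

```python
import json
import urllib.parse
import urllib.request

BASE_URL = "https://api.anthropic.com"
USERS_PATH = "/v1/organizations/analytics/users"


def build_users_request(api_key, params=None):
    """Hypothetical helper: build the GET request without sending it."""
    url = BASE_URL + USERS_PATH
    if params:
        # Parameter names are caller-supplied; check the reference for valid ones.
        url += "?" + urllib.parse.urlencode(params)
    headers = {"x-api-key": api_key, "anthropic-version": "2026-10-21"}
    return urllib.request.Request(url, headers=headers, method="GET")


def fetch_users(api_key, params=None):
    """Hypothetical helper: send the request and parse the JSON body."""
    request = build_users_request(api_key, params)
    with urllib.request.urlopen(request, timeout=30) as response:
        return json.load(response)


# Inspect the request locally; this makes no network call.
request = build_users_request("YOUR_API_KEY")
print(request.get_method(), request.full_url)
# GET https://api.anthropic.com/v1/organizations/analytics/users
```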